---
title: Claude Platform OAuth
url: https://platform.claude.com/docs/en/manage-claude/oauth-apps/overview
description: Let your users sign in or pay for usage with their Claude account.
---

<Warning>
  Claude Platform OAuth is a Beta Service: prerelease software provided under your agreement with Anthropic, such as the [Commercial Terms of Service](https://www.anthropic.com/legal/commercial-terms), and the [Service Specific Terms](https://www.anthropic.com/legal/service-specific-terms). Endpoints, parameters, and behavior can change during the beta. It might not be suitable for production use.
</Warning>

If your users already use Claude, you might want to let them sign up without creating a new password, or pay for usage through their own Claude organization. With Claude Platform OAuth, people use their Claude account to approve what your product asks for. It powers features such as these:

* [Signing in with Claude](https://platform.claude.com/docs/en/manage-claude/oauth-apps/sign-in-with-claude) lets your users sign up for and log in to your product with their Claude account.
* [Linked billing](https://platform.claude.com/docs/en/manage-claude/oauth-apps/linked-billing) lets your customers pay for the Claude usage in your product through their own Claude organization.

To call Claude for your own product with your organization’s credentials, you don’t need an OAuth app: see [Authentication](https://platform.claude.com/docs/en/manage-claude/authentication).

The rest of this page, up to [Choose your path](https://platform.claude.com/docs/en/manage-claude/oauth-apps/overview#choose-your-path), uses Linked billing to explain OAuth apps. For the sign-in flow, see [How signing in with Claude works](https://platform.claude.com/docs/en/manage-claude/oauth-apps/sign-in-with-claude#how-it-works).

To offer Linked billing, you need an OAuth app and an [identity provider](https://platform.claude.com/docs/en/manage-claude/oauth-apps/overview#no-client-secret) that issues tokens to your back end. Your customers need a Claude organization that pays Anthropic directly: see [Eligible customers](https://platform.claude.com/docs/en/manage-claude/oauth-apps/linked-billing#eligible-customers).

## How it works

A customer approves your app once. That approval creates a connection, which ties their Claude organization to your app until either you or the customer ends it.
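
Because a connection outlives the approval, your back end needs a record of which customer it belongs to and whether it’s still active. Here is a minimal in-memory sketch of that record. All class, method, and field names, such as `Connection`, `ConnectionStore`, and `customer_id`, are hypothetical and aren’t part of any Anthropic API.

```python
from dataclasses import dataclass, field


@dataclass
class Connection:
    """Hypothetical record of one customer's link to your app."""

    customer_id: str  # Your own identifier for the customer (assumption)
    connection_id: str  # The ID that Anthropic returns for the connection
    tokens: dict[str, str] = field(repr=False)  # Kept out of repr() and logs
    active: bool = True


class ConnectionStore:
    """Hypothetical in-memory store, keyed by your customer ID."""

    def __init__(self) -> None:
        self._by_customer: dict[str, Connection] = {}

    def link(self, connection: Connection) -> None:
        # Linking again replaces any earlier record for the same customer.
        self._by_customer[connection.customer_id] = connection

    def end(self, customer_id: str) -> None:
        # Mark the local record as ended and discard its tokens.
        connection = self._by_customer.get(customer_id)
        if connection is not None:
            connection.active = False
            connection.tokens.clear()

    def is_linked(self, customer_id: str) -> bool:
        connection = self._by_customer.get(customer_id)
        return connection is not None and connection.active
```

The customer can also end the connection from their side, so a local `active` flag reflects only what your back end last learned. A production store would likely use a database and encrypt the tokens.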

A user at your customer’s company clicks the [Link your Claude organization button](https://platform.claude.com/docs/en/manage-claude/oauth-apps/buttons#linked-billing) in your product. Your back end redirects their browser to Claude’s approval page on `auth.claude.com`. If the user has the Admin or Billing role in the customer’s organization, they can approve your app, and the browser returns to your back end with a one-time code. Your back end exchanges the code for the connection’s ID and OAuth tokens. After that, Anthropic can bill the customer’s organization for requests that your back end makes on the customer’s behalf.

<Frame>
  ![Sequence diagram: the person approves your app at auth.claude.com, then your back end exchanges the one-time code](https://platform.claude.com/docs/images/linked-billing-round-trip.svg)

  Three participants side by side: the customer's browser, your back end, and auth.claude.com, with time running down. The person clicks the link button, and the browser sends the click to your back end. Your back end redirects the browser to Claude's approval page. In the browser, the person signs in to auth.claude.com and approves your app. Then, auth.claude.com redirects the browser back with a one-time code, and the browser delivers the code to your back end. Your back end sends the code to auth.claude.com in the code exchange and gets back the connection ID and OAuth tokens.
</Frame>

Someone without the Admin or Billing role can’t approve your app: see [What your customers see](https://platform.claude.com/docs/en/manage-claude/oauth-apps/linked-billing/what-your-customers-see#approving-the-link). If you know OAuth, this is the authorization code flow with Proof Key for Code Exchange (PKCE).
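
The authorization request and the return trip can be sketched with the parameters from OAuth 2.0 (RFC 6749) and PKCE (RFC 7636), plus the fields that Linked billing adds. This is a minimal sketch: your back end sends the parameters, with the `S256` challenge method, as a JSON body to `https://auth.claude.com/v1/oauth/par`. The function names are hypothetical, and the client ID, redirect URI, user profile ID, and client assertion are left as inputs. For the exact values, see [OAuth endpoints and parameters](https://platform.claude.com/docs/en/manage-claude/oauth-apps/endpoints-and-parameters).

```python
import base64
import hashlib
import hmac
import secrets
from urllib.parse import parse_qs, urlsplit


def s256_challenge(verifier: str) -> str:
    """Derive the PKCE S256 code challenge from a code verifier (RFC 7636)."""
    digest = hashlib.sha256(verifier.encode("ascii")).digest()
    return base64.urlsafe_b64encode(digest).rstrip(b"=").decode("ascii")


def start_link(
    client_id: str, redirect_uri: str, user_profile_id: str, client_assertion: str
) -> tuple[dict[str, str], dict[str, str]]:
    """Hypothetical helper: return the request body and the values to keep server-side."""
    verifier = secrets.token_urlsafe(32)  # 43 characters, the RFC 7636 minimum
    state = secrets.token_urlsafe(16)  # Ties the callback to this user's session
    # POST this body as JSON to https://auth.claude.com/v1/oauth/par.
    body = {
        "response_type": "code",
        "client_id": client_id,
        "redirect_uri": redirect_uri,
        "scope": "billing:attribution",
        "connection_type": "organization_shared",
        "connection_auth_target": "platform",
        "user_profile_id": user_profile_id,
        "state": state,
        "code_challenge": s256_challenge(verifier),
        "code_challenge_method": "S256",
        "client_assertion_type": "urn:ietf:params:oauth:client-assertion-type:jwt-bearer",
        "client_assertion": client_assertion,
    }
    return body, {"state": state, "code_verifier": verifier}


def read_callback(callback_url: str, expected_state: str) -> str:
    """Hypothetical helper: check the callback and return the one-time code."""
    params = parse_qs(urlsplit(callback_url).query)
    state = params.get("state", [""])[0]
    # Reject callbacks that this session didn't start.
    if not hmac.compare_digest(state.encode(), expected_state.encode()):
        raise ValueError("state mismatch")
    if params.get("iss", [""])[0] != "https://identity.anthropic.com/users":
        raise ValueError("iss mismatch")
    # Failures arrive in the `error` parameter.
    if "error" in params:
        raise ValueError(f"approval failed: {params['error'][0]}")
    if "code" not in params:
        raise ValueError("missing code")
    return params["code"][0]
```

Only the challenge goes into this request. The verifier stays on your back end until the code exchange, so someone who intercepts the one-time code can’t redeem it without the verifier.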

### Your OAuth app

Your OAuth app is your product’s registration with Anthropic. An Admin of your Claude organization creates the app in the Claude Console, and the app gives your product a client ID. On the approval page, customers see the app’s name, its logo, and what it asks for.

### An identity provider for your back end

Your back end can authenticate its requests to `auth.claude.com` with a token from your identity provider, through [Workload Identity Federation](https://platform.claude.com/docs/en/manage-claude/workload-identity-federation). Any OpenID Connect issuer works, and there are [guides for common identity providers](https://platform.claude.com/docs/en/manage-claude/workload-identity-federation#identity-providers).
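
To show where that token fits, here is a minimal sketch of a code exchange request that carries it. `auth.claude.com` receives the token in the JWT client assertion parameters from RFC 7523, sent in a JSON body. The `build_code_exchange` and `get_idp_token` names are hypothetical, and the token endpoint (`https://auth.claude.com/v1/oauth/token`) is left as an input. The function builds the request but doesn’t send it.

```python
import json
from collections.abc import Callable
from urllib.request import Request

# Assertion type defined by RFC 7523 for authenticating a client with a JWT.
JWT_BEARER = "urn:ietf:params:oauth:client-assertion-type:jwt-bearer"


def build_code_exchange(
    token_endpoint: str,
    client_id: str,
    redirect_uri: str,
    code: str,
    code_verifier: str,
    get_idp_token: Callable[[], str],
) -> Request:
    """Hypothetical helper: build the POST that trades the one-time code for tokens."""
    body = json.dumps(
        {
            # Standard authorization code and PKCE fields (RFC 6749, RFC 7636).
            "grant_type": "authorization_code",
            "code": code,
            "redirect_uri": redirect_uri,
            "client_id": client_id,
            "code_verifier": code_verifier,
            # The identity provider token is sent as a client assertion.
            "client_assertion_type": JWT_BEARER,
            "client_assertion": get_idp_token(),
        }
    ).encode("utf-8")
    return Request(
        token_endpoint,
        data=body,
        method="POST",
        headers={"Content-Type": "application/json"},
    )
```

Passing `get_idp_token` as a function, rather than a string, lets each request fetch a current token, which matters because identity provider tokens are typically short-lived.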

## Choose your path

Start with the task you have now. To build a Linked billing integration, [set up your app](https://platform.claude.com/docs/en/manage-claude/oauth-apps/linked-billing/set-up-your-app), [link and bill a test customer](https://platform.claude.com/docs/en/manage-claude/oauth-apps/linked-billing/link-and-bill-a-customer), and then [test and publish your app](https://platform.claude.com/docs/en/manage-claude/oauth-apps/linked-billing/test-and-publish). Until your app is live, only its test users can link it, so [add your test customer’s approver](https://platform.claude.com/docs/en/manage-claude/oauth-apps/linked-billing/test-and-publish#add-test-users) as a test user before you try to link.

To support signing in with Claude, [set up your app for sign-in](https://platform.claude.com/docs/en/manage-claude/oauth-apps/sign-in-with-claude-setup), and then let people [sign up from your connector](https://platform.claude.com/docs/en/manage-claude/oauth-apps/sign-in-from-your-connector) or [sign in from your product](https://platform.claude.com/docs/en/manage-claude/oauth-apps/sign-in-with-claude-flow). To open the app to any Claude user, [publish it for review](https://platform.claude.com/docs/en/manage-claude/oauth-apps/sign-in-with-claude-setup#publish-the-app).

<CardGroup cols={2}>
  <Card title="Linked billing" icon="coins" href="https://platform.claude.com/docs/en/manage-claude/oauth-apps/linked-billing">
    Decide whether Linked billing fits your product and your customers
  </Card>

  <Card title="Set up your app for Linked billing" icon="settings" href="https://platform.claude.com/docs/en/manage-claude/oauth-apps/linked-billing/set-up-your-app">
    Register your app, then go on to link and bill a customer
  </Card>

  <Card title="Manage linked customers" icon="list" href="https://platform.claude.com/docs/en/manage-claude/oauth-apps/linked-billing/manage-customers">
    Support a linked customer, check whether they’re still linked, or link them again
  </Card>

  <Card title="Linked billing errors" icon="triangle-alert" href="https://platform.claude.com/docs/en/manage-claude/oauth-apps/linked-billing/errors">
    Fix an error that linking or billing returns
  </Card>

  <Card title="What your customers see" icon="browser" href="https://platform.claude.com/docs/en/manage-claude/oauth-apps/linked-billing/what-your-customers-see">
    For product and support teams: the approval page, spend caps, and emails that your customers see
  </Card>

  <Card title="OAuth endpoints and parameters" icon="book" href="https://platform.claude.com/docs/en/manage-claude/oauth-apps/endpoints-and-parameters">
    Look up an exact endpoint, parameter, scope, OAuth token field, or error
  </Card>

  <Card title="Let people sign in with Claude" icon="fingerprint" href="https://platform.claude.com/docs/en/manage-claude/oauth-apps/sign-in-with-claude">
    Decide whether sign-in with a Claude account fits your product
  </Card>

  <Card title="Add Claude as a sign-in option for your connector" icon="link" href="https://claude.com/docs/connectors/building/sign-in-with-claude">
    For connector developers: the benefits, the requirements, and what your users see
  </Card>
</CardGroup>