---
title: Claude buttons
url: https://platform.claude.com/docs/en/manage-claude/oauth-apps/buttons
description: Add a Claude button for sign-in or Linked billing to your application.
---

<Warning>
  Claude Platform OAuth is a Beta Service: prerelease software provided under your agreement with Anthropic, such as the [Commercial Terms of Service](https://www.anthropic.com/legal/commercial-terms), and the [Service Specific Terms](https://www.anthropic.com/legal/service-specific-terms). Endpoints, parameters, and behavior can change during the beta. It might not be suitable for production use.
</Warning>

This page lists the words, HTML, CSS, colors, sizes, and logo of the [sign-in button](https://platform.claude.com/docs/en/manage-claude/oauth-apps/buttons#sign-in-with-claude) and the [Linked billing button](https://platform.claude.com/docs/en/manage-claude/oauth-apps/buttons#linked-billing). Both buttons have the same design.

## Sign-in button

For [signing in with Claude](https://platform.claude.com/docs/en/manage-claude/oauth-apps/sign-in-with-claude), put the button next to your other sign-in options. Use any of these phrases:

* Sign in with Claude
* Sign up with Claude
* Continue with Claude
* Log in with Claude
* Link your Claude account
* Link your Claude identity

Point the `href` (`/auth/claude` in the sample) to your back end’s [route that starts the sign-in](https://platform.claude.com/docs/en/manage-claude/oauth-apps/sign-in-with-claude-flow#start-the-sign-in). For how you may use the Claude name and logo, see the [Linked Identity Terms](https://www.anthropic.com/legal/linked-identity-terms). The sample needs the [button CSS](https://platform.claude.com/docs/en/manage-claude/oauth-apps/buttons#copy-the-html-and-css).

<Accordion title="Sample HTML for the sign-in button">
  ```html sign-in-with-claude.html
  <a class="claude-button" href="/auth/claude">
    <svg xmlns="http://www.w3.org/2000/svg" viewBox="0 0 24 24" width="20" height="20" aria-hidden="true">
      <path fill="#D97757" d="M11.376 24L10.776 23.544L10.44 22.8L10.776 21.312L11.16 19.392L11.472 17.856L11.76 15.96
        L11.928 15.336L11.904 15.288L11.784 15.312L10.344 17.28L8.16 20.232L6.432 22.056
        L6.024 22.224L5.304 21.864L5.376 21.192L5.784 20.616L8.16 17.568L9.6 15.672L10.536 14.592
        L10.512 14.448H10.464L4.128 18.576L3 18.72L2.496 18.264L2.568 17.52L2.808 17.28L4.704 15.96
        L9.432 13.32L9.504 13.08L9.432 12.96H9.192L8.4 12.912L5.712 12.84L3.384 12.744L1.104 12.624
        L0.528 12.504L0 11.784L0.048 11.424L0.528 11.112L1.224 11.16L2.736 11.28L5.016 11.424
        L6.672 11.52L9.12 11.784H9.504L9.552 11.616L9.432 11.52L9.336 11.424L6.96 9.84L4.416 8.16
        L3.072 7.176L2.352 6.672L1.992 6.216L1.848 5.208L2.496 4.488L3.384 4.56L3.6 4.608
        L4.488 5.304L6.384 6.768L8.88 8.616L9.24 8.904L9.408 8.808V8.736L9.24 8.472L7.896 6.024
        L6.456 3.528L5.808 2.496L5.64 1.872C5.576 1.656 5.544 1.416 5.544 1.152L6.288 0.144001
        L6.696 0L7.704 0.144001L8.112 0.504001L8.736 1.92L9.72 4.152L11.28 7.176L11.736 8.088
        L11.976 8.904L12.072 9.168H12.24V9.024L12.36 7.296L12.6 5.208L12.84 2.52L12.912 1.752
        L13.296 0.840001L14.04 0.360001L14.616 0.624001L15.096 1.32L15.024 1.752L14.76 3.6
        L14.184 6.504L13.824 8.472H14.04L14.28 8.208L15.264 6.912L16.92 4.848L17.64 4.032
        L18.504 3.12L19.056 2.688H20.088L20.832 3.816L20.496 4.992L19.44 6.336L18.552 7.464
        L17.28 9.168L16.512 10.536L16.584 10.632H16.752L19.608 10.008L21.168 9.744L22.992 9.432
        L23.832 9.816L23.928 10.2L23.592 11.016L21.624 11.496L19.32 11.952L15.888 12.768
        L15.84 12.792L15.888 12.864L17.424 13.008L18.096 13.056H19.728L22.752 13.272L23.544 13.8
        L24 14.424L23.928 14.928L22.704 15.528L21.072 15.144L17.232 14.232L15.936 13.92H15.744
        V14.016L16.848 15.096L18.84 16.896L21.36 19.224L21.48 19.8L21.168 20.28L20.832 20.232
        L18.624 18.552L17.76 17.808L15.84 16.2H15.72V16.368L16.152 17.016L18.504 20.544
        L18.624 21.624L18.456 21.96L17.832 22.176L17.184 22.056L15.792 20.136L14.376 17.952
        L13.224 16.008L13.104 16.104L12.408 23.352L12.096 23.712L11.376 24Z"/>
    </svg>
    Sign in with Claude
  </a>
  ```
</Accordion>

## Linked billing button

For [Linked billing](https://platform.claude.com/docs/en/manage-claude/oauth-apps/linked-billing), use this phrase: **Link your Claude organization**.

Point the `href` (`/claude/billing/link` in the sample) to your back end’s [route that starts the approval](https://platform.claude.com/docs/en/manage-claude/oauth-apps/linked-billing/link-and-bill-a-customer#send-them-to-approve). For how you may use the Claude name and logo, see the [Linked Billing Beta Terms](https://www.anthropic.com/legal/linked-billing-terms). The sample needs the [button CSS](https://platform.claude.com/docs/en/manage-claude/oauth-apps/buttons#copy-the-html-and-css).

<Accordion title="Sample HTML for the Link your Claude organization button">
  ```html link-your-claude-organization.html
  <a class="claude-button" href="/claude/billing/link">
    <svg xmlns="http://www.w3.org/2000/svg" viewBox="0 0 24 24" width="20" height="20" aria-hidden="true">
      <path fill="#D97757" d="M11.376 24L10.776 23.544L10.44 22.8L10.776 21.312L11.16 19.392L11.472 17.856L11.76 15.96
        L11.928 15.336L11.904 15.288L11.784 15.312L10.344 17.28L8.16 20.232L6.432 22.056
        L6.024 22.224L5.304 21.864L5.376 21.192L5.784 20.616L8.16 17.568L9.6 15.672L10.536 14.592
        L10.512 14.448H10.464L4.128 18.576L3 18.72L2.496 18.264L2.568 17.52L2.808 17.28L4.704 15.96
        L9.432 13.32L9.504 13.08L9.432 12.96H9.192L8.4 12.912L5.712 12.84L3.384 12.744L1.104 12.624
        L0.528 12.504L0 11.784L0.048 11.424L0.528 11.112L1.224 11.16L2.736 11.28L5.016 11.424
        L6.672 11.52L9.12 11.784H9.504L9.552 11.616L9.432 11.52L9.336 11.424L6.96 9.84L4.416 8.16
        L3.072 7.176L2.352 6.672L1.992 6.216L1.848 5.208L2.496 4.488L3.384 4.56L3.6 4.608
        L4.488 5.304L6.384 6.768L8.88 8.616L9.24 8.904L9.408 8.808V8.736L9.24 8.472L7.896 6.024
        L6.456 3.528L5.808 2.496L5.64 1.872C5.576 1.656 5.544 1.416 5.544 1.152L6.288 0.144001
        L6.696 0L7.704 0.144001L8.112 0.504001L8.736 1.92L9.72 4.152L11.28 7.176L11.736 8.088
        L11.976 8.904L12.072 9.168H12.24V9.024L12.36 7.296L12.6 5.208L12.84 2.52L12.912 1.752
        L13.296 0.840001L14.04 0.360001L14.616 0.624001L15.096 1.32L15.024 1.752L14.76 3.6
        L14.184 6.504L13.824 8.472H14.04L14.28 8.208L15.264 6.912L16.92 4.848L17.64 4.032
        L18.504 3.12L19.056 2.688H20.088L20.832 3.816L20.496 4.992L19.44 6.336L18.552 7.464
        L17.28 9.168L16.512 10.536L16.584 10.632H16.752L19.608 10.008L21.168 9.744L22.992 9.432
        L23.832 9.816L23.928 10.2L23.592 11.016L21.624 11.496L19.32 11.952L15.888 12.768
        L15.84 12.792L15.888 12.864L17.424 13.008L18.096 13.056H19.728L22.752 13.272L23.544 13.8
        L24 14.424L23.928 14.928L22.704 15.528L21.072 15.144L17.232 14.232L15.936 13.92H15.744
        V14.016L16.848 15.096L18.84 16.896L21.36 19.224L21.48 19.8L21.168 20.28L20.832 20.232
        L18.624 18.552L17.76 17.808L15.84 16.2H15.72V16.368L16.152 17.016L18.504 20.544
        L18.624 21.624L18.456 21.96L17.832 22.176L17.184 22.056L15.792 20.136L14.376 17.952
        L13.224 16.008L13.104 16.104L12.408 23.352L12.096 23.712L11.376 24Z"/>
    </svg>
    Link your Claude organization
  </a>
  ```
</Accordion>

## HTML and CSS

<Frame caption="The button in light and dark">
  ![Link your Claude organization button, light and dark, with the Claude logo before its words](https://platform.claude.com/docs/images/claude-link-button.svg)
</Frame>

You may change only two things about the button’s look: its size, and whether you use the light or the dark button. Keep the font, the colors, and the logo’s size relative to the words as [Colors and sizes](https://platform.claude.com/docs/en/manage-claude/oauth-apps/buttons#colors) shows them.

The button’s CSS and HTML fit into your page like this:

* **CSS:** Put the `<style>` block from **Button CSS** in your page’s `<head>`. If your Content Security Policy doesn’t allow inline styles, put the block’s rules in your style sheet instead.
* **HTML:** Put the `<a>` element from the sample HTML where the button appears. It holds the logo as inline SVG, so your Content Security Policy doesn’t need an Anthropic host for the button.
* **Dark button:** Add the `claude-button-dark` class beside `claude-button` on the element.
* **Size:** To resize the button, change only the `font-size` line in **Button CSS**, not the size inside the `font` line. The `font-size` line comes after the `font` shorthand, so it overrides the size set there.
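
The following is a minimal sketch of how these pieces might fit together on one page that uses the dark button. It assumes a policy that blocks inline styles, so the rules live in a style sheet. The path `/css/claude-button.css` is hypothetical, and a comment stands in for the logo’s `<svg>` element.

```html sign-in-page.html
<!DOCTYPE html>
<html lang="en">
  <head>
    <meta charset="utf-8">
    <title>Sign in</title>
    <!-- Hypothetical path: a file with the rules from Button CSS, without the style tags -->
    <link rel="stylesheet" href="/css/claude-button.css">
  </head>
  <body>
    <!-- Both classes together give the dark button -->
    <a class="claude-button claude-button-dark" href="/auth/claude">
      <!-- Paste the svg element from the sample HTML here -->
      Sign in with Claude
    </a>
  </body>
</html>
```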

<Accordion title="Button CSS">
  ```html claude-button.html
  <style>
    /* Each size except the border and the focus outline is written as calc(Nem / 14), where N is
       its size in pixels when the text is 14 pixels. To resize the button, change only font-size. */
    .claude-button {
      --claude-button-fill: #FFFFFF;
      --claude-button-fill-hover: #F5F4ED;
      --claude-button-text: #141413;
      --claude-button-border: #87867F;
      display: inline-flex;
      align-items: center;
      justify-content: center;
      gap: calc(10em / 14);
      box-sizing: border-box;
      min-height: calc(40em / 14);
      padding: calc(8em / 14) calc(12em / 14);
      border: 1px solid var(--claude-button-border);
      border-radius: calc(8em / 14);
      background: var(--claude-button-fill);
      font: 500 0.875rem/1.4286 ui-sans-serif, system-ui, -apple-system, "Segoe UI",
        Roboto, "Helvetica Neue", Arial, sans-serif;
      font-size: 0.875rem;
      letter-spacing: normal;
      text-transform: none;
      cursor: pointer;
    }
    .claude-button-dark {
      --claude-button-fill: #141413;
      --claude-button-fill-hover: #262624;
      --claude-button-text: #FAF9F5;
      --claude-button-border: #73726C;
    }
    .claude-button,
    .claude-button:link,
    .claude-button:visited,
    .claude-button:hover,
    .claude-button:focus,
    .claude-button:active {
      color: var(--claude-button-text);
      text-decoration: none;
    }
    .claude-button:hover {
      background: var(--claude-button-fill-hover);
    }
    .claude-button:focus-visible {
      outline: 2px solid var(--claude-button-text);
      outline-offset: 2px;
      box-shadow: 0 0 0 2px var(--claude-button-fill);
    }
    .claude-button svg {
      flex: none;
      width: calc(20em / 14);
      height: calc(20em / 14);
    }
    .claude-button path {
      fill: #D97757;
      stroke: none;
    }
  </style>
  ```
</Accordion>

If your route needs a form submission, such as a `POST`, replace the `<a>` element with a `<button type="submit" class="claude-button">` inside a form. The button holds the same logo and words, and the same styles apply. Set the form’s `action` to your route. If your Content Security Policy has a `form-action` directive, add `https://auth.claude.com` to it because your route redirects there.
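
A minimal sketch of the form version might look like this. It assumes that `/auth/claude` accepts a `POST` and that you set the policy in a `<meta>` element; an HTTP response header can carry the same directive. The `csrf_token` field is hypothetical, so use the name and value that your framework expects, if any.

```html sign-in-form.html
<!-- In the head: allow submissions to your own origin and the redirect that follows.
     Merge this directive into your existing policy. -->
<meta http-equiv="Content-Security-Policy"
      content="form-action 'self' https://auth.claude.com">

<!-- In the body: assumes the route accepts POST -->
<form method="post" action="/auth/claude">
  <!-- Hypothetical field: your server fills in the value -->
  <input type="hidden" name="csrf_token" value="">
  <button type="submit" class="claude-button">
    <!-- Paste the svg element from the sample HTML here -->
    Sign in with Claude
  </button>
</form>
```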

A more specific rule in your own style sheet, such as one for `.nav a`, can override the button’s styles. The button then no longer matches the picture above or the tables in [Colors and sizes](https://platform.claude.com/docs/en/manage-claude/oauth-apps/buttons#colors). To keep its design, write such a rule so that it skips elements with the `claude-button` class.
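
One way to skip the button is the `:not()` pseudo-class, as in this sketch. The `padding` and `background` values are hypothetical stand-ins for your own styles.

```html nav-styles.html
<style>
  /* A plain ".nav a" selector is more specific than ".claude-button",
     so its padding and background would replace the button's.
     This selector matches the same links but leaves the button out. */
  .nav a:where(:not(.claude-button)) {
    padding: 4px 8px;        /* hypothetical value */
    background: transparent; /* hypothetical value */
  }
</style>
```

The `:where()` wrapper adds no specificity, so the rule keeps the weight of `.nav a`. Writing `.nav a:not(.claude-button)` also skips the button, but it adds the weight of one more class, which can change how the rule competes with your other styles.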

## Colors and sizes

The light and dark buttons use these colors:

| Part | Light button | Dark button |
| ----- | ----- | ----- |
| Background | `#FFFFFF` | `#141413` |
| Text | `#141413` | `#FAF9F5` |
| Border | `#87867F` | `#73726C` |
| Background on hover | `#F5F4ED` | `#262624` |
| Logo | `#D97757` | `#D97757` |
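
The first four rows correspond to the custom properties in **Button CSS**. If your page follows the visitor’s system theme, one option is to apply the dark column inside a media query, as in this sketch. The `claude-button-auto` class is hypothetical and isn’t part of **Button CSS**.

```html claude-button-auto.html
<style>
  /* Hypothetical class: light button by default, dark button when the system theme is dark */
  @media (prefers-color-scheme: dark) {
    /* Two classes outweigh ".claude-button", so the order of the rules doesn't matter */
    .claude-button.claude-button-auto {
      --claude-button-fill: #141413;
      --claude-button-fill-hover: #262624;
      --claude-button-text: #FAF9F5;
      --claude-button-border: #73726C;
    }
  }
</style>

<a class="claude-button claude-button-auto" href="/auth/claude">
  <!-- Paste the svg element from the sample HTML here -->
  Sign in with Claude
</a>
```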

At the default font size of 14 pixels, on a page whose root font size is 16 pixels, the button has these sizes:

| Part | Size |
| ----- | ----- |
| Height | 40 pixels |
| Padding | 8 pixels above and below, 12 pixels at the sides |
| Corner radius | 8 pixels |
| Border | 1 pixel |
| Logo | 20 by 20 pixels |
| Gap between the logo and the words | 10 pixels |
| Text | 14 pixels, weight 500, in the system’s sans-serif font |
| Focus outline | 2 pixels wide in the text color, offset 2 pixels from the button, with a 2-pixel ring in the background color filling the gap |

Every size except the border and the focus outline scales with the button’s font size.
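
Because each scaling size is written as `calc(Nem / 14)`, a size of N pixels in the table becomes N × (font size in pixels) / 14. As a worked example, this sketch sets the text to 21 pixels, an arbitrary choice that makes the factor 1.5, and assumes a root font size of 16 pixels. It shows only the declaration that changes; the rest of the rule in **Button CSS** stays as it is.

```html claude-button-large.html
<style>
  .claude-button {
    /* Assumes a 16-pixel root: 1.3125 x 16 = 21 pixels, so the factor is 21 / 14 = 1.5.
       Height:        40 x 1.5 = 60 pixels
       Padding:       8 x 1.5 = 12 pixels above and below, 12 x 1.5 = 18 pixels at the sides
       Corner radius: 8 x 1.5 = 12 pixels
       Logo:          20 x 1.5 = 30 by 30 pixels
       Gap:           10 x 1.5 = 15 pixels
       The border stays 1 pixel, and the focus outline stays 2 pixels. */
    font-size: 1.3125rem;
  }
</style>
```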

## Logo file

For a button built without HTML, such as in a mobile or desktop app, use the following logo file, `claude-logo.svg`. Give that button the colors and sizes in [Colors and sizes](https://platform.claude.com/docs/en/manage-claude/oauth-apps/buttons#colors). If you resize it, scale its parts together as that section describes. As in the sample HTML, hide the logo from screen readers, because the words already name the button.

<Accordion title="claude-logo.svg">
  <File filename="claude-logo.svg" size="sm">
    ```xml
    <svg xmlns="http://www.w3.org/2000/svg" viewBox="0 0 24 24" width="24" height="24">
      <path fill="#D97757"
        d="M11.376 24L10.776 23.544L10.44 22.8L10.776 21.312L11.16 19.392L11.472 17.856L11.76 15.96
          L11.928 15.336L11.904 15.288L11.784 15.312L10.344 17.28L8.16 20.232L6.432 22.056
          L6.024 22.224L5.304 21.864L5.376 21.192L5.784 20.616L8.16 17.568L9.6 15.672L10.536 14.592
          L10.512 14.448H10.464L4.128 18.576L3 18.72L2.496 18.264L2.568 17.52L2.808 17.28L4.704 15.96
          L9.432 13.32L9.504 13.08L9.432 12.96H9.192L8.4 12.912L5.712 12.84L3.384 12.744L1.104 12.624
          L0.528 12.504L0 11.784L0.048 11.424L0.528 11.112L1.224 11.16L2.736 11.28L5.016 11.424
          L6.672 11.52L9.12 11.784H9.504L9.552 11.616L9.432 11.52L9.336 11.424L6.96 9.84L4.416 8.16
          L3.072 7.176L2.352 6.672L1.992 6.216L1.848 5.208L2.496 4.488L3.384 4.56L3.6 4.608
          L4.488 5.304L6.384 6.768L8.88 8.616L9.24 8.904L9.408 8.808V8.736L9.24 8.472L7.896 6.024
          L6.456 3.528L5.808 2.496L5.64 1.872C5.576 1.656 5.544 1.416 5.544 1.152L6.288 0.144001
          L6.696 0L7.704 0.144001L8.112 0.504001L8.736 1.92L9.72 4.152L11.28 7.176L11.736 8.088
          L11.976 8.904L12.072 9.168H12.24V9.024L12.36 7.296L12.6 5.208L12.84 2.52L12.912 1.752
          L13.296 0.840001L14.04 0.360001L14.616 0.624001L15.096 1.32L15.024 1.752L14.76 3.6
          L14.184 6.504L13.824 8.472H14.04L14.28 8.208L15.264 6.912L16.92 4.848L17.64 4.032
          L18.504 3.12L19.056 2.688H20.088L20.832 3.816L20.496 4.992L19.44 6.336L18.552 7.464
          L17.28 9.168L16.512 10.536L16.584 10.632H16.752L19.608 10.008L21.168 9.744L22.992 9.432
          L23.832 9.816L23.928 10.2L23.592 11.016L21.624 11.496L19.32 11.952L15.888 12.768
          L15.84 12.792L15.888 12.864L17.424 13.008L18.096 13.056H19.728L22.752 13.272L23.544 13.8
          L24 14.424L23.928 14.928L22.704 15.528L21.072 15.144L17.232 14.232L15.936 13.92H15.744
          V14.016L16.848 15.096L18.84 16.896L21.36 19.224L21.48 19.8L21.168 20.28L20.832 20.232
          L18.624 18.552L17.76 17.808L15.84 16.2H15.72V16.368L16.152 17.016L18.504 20.544
          L18.624 21.624L18.456 21.96L17.832 22.176L17.184 22.056L15.792 20.136L14.376 17.952
          L13.224 16.008L13.104 16.104L12.408 23.352L12.096 23.712L11.376 24Z"/>
    </svg>
    ```
  </File>
</Accordion>

## Next steps

<CardGroup cols={2}>
  <Card title="What your customers see" icon="browser" href="https://platform.claude.com/docs/en/manage-claude/oauth-apps/linked-billing/what-your-customers-see">
    The approval page, spend caps, and emails that your customers see, so that you can support them
  </Card>

  <Card title="Test and publish your app" icon="rocket" href="https://platform.claude.com/docs/en/manage-claude/oauth-apps/linked-billing/test-and-publish">
    For Linked billing: add test users, publish your app, and change or delete it
  </Card>
</CardGroup>