---
title: OAuth endpoints and parameters
url: https://platform.claude.com/docs/en/manage-claude/oauth-apps/endpoints-and-parameters
description: The endpoints, parameters, scopes, OAuth tokens, lifetimes, and errors of Claude Platform OAuth, in the order a request uses them.
---

<Warning>
  Claude Platform OAuth is a Beta Service: prerelease software provided under your agreement with Anthropic, such as the [Commercial Terms of Service](https://www.anthropic.com/legal/commercial-terms), and the [Service Specific Terms](https://www.anthropic.com/legal/service-specific-terms). Endpoints, parameters, and behavior can change during the beta. It might not be suitable for production use.
</Warning>

This page lists the values that [Claude Platform OAuth](https://platform.claude.com/docs/en/manage-claude/oauth-apps/overview) requests use, in the order a request uses them, followed by the [terms used on these pages](https://platform.claude.com/docs/en/manage-claude/oauth-apps/endpoints-and-parameters#terms). For sign-in requests, also use [Sign-in scopes, tokens, and claims](https://platform.claude.com/docs/en/manage-claude/oauth-apps/sign-in-with-claude-scopes-tokens-and-claims), and follow that page where the two differ.

## Endpoints

| Endpoint | URL |
| ----- | ----- |
| Authorization endpoint (the approval page) | `https://auth.claude.com/oauth/authorize` |
| Pushed authorization request (PAR) endpoint | `https://auth.claude.com/v1/oauth/par` |
| Token endpoint | `https://auth.claude.com/v1/oauth/token` |
| Revocation endpoint | `https://auth.claude.com/v1/oauth/revoke` |
| Claude API ([user profiles](https://platform.claude.com/docs/en/manage-claude/user-profiles) and requests that bill a customer) | `https://api.anthropic.com` |

## Client authentication

`auth.claude.com` authenticates your app with a variation of the `private_key_jwt` method ([RFC 7523](https://www.rfc-editor.org/rfc/rfc7523)). Your identity provider, not your app, issues and signs the client assertion. The assertion’s `iss` is your identity provider’s issuer, and its `aud` is your app’s configured audience, not your client ID or the full URL of the endpoint. `auth.claude.com` checks the assertion against the keys registered for that issuer and against your app’s settings.

Send these parameters in the body of every `POST` request to the PAR, token, and revocation endpoints.

| Parameter | Value |
| ----- | ----- |
| `client_id` | Your OAuth app’s client ID, required even with a client assertion |
| `client_assertion_type` | `urn:ietf:params:oauth:client-assertion-type:jwt-bearer` |
| `client_assertion` | A JWT from your identity provider with the claims in [Client assertion claims](https://platform.claude.com/docs/en/manage-claude/oauth-apps/endpoints-and-parameters#client-assertion-claims) |

These rules apply to each request:

* **Body:** It can be JSON or form-encoded (`application/x-www-form-urlencoded`). Set the `Content-Type` header to match.
* **Query string:** `auth.claude.com` rejects credentials in a URL query string.
* **HTTP Basic:** Don’t send an HTTP Basic `Authorization` header. `auth.claude.com` doesn’t read credentials from it, and the PAR endpoint can refuse a request that has one.

This page shows client assertions. A confidential client can use a [client secret](https://platform.claude.com/docs/en/manage-claude/oauth-apps/sign-in-with-claude-setup#use-a-client-secret) instead: send `client_secret` in the request body in place of `client_assertion_type` and `client_assertion`.
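
The following minimal sketch shows one way to follow these rules with a form-encoded body. The helpers `client_auth` and `build_post` are hypothetical, and the client ID and assertion are placeholders. The code builds the request but doesn’t send it.

```python
from urllib.parse import urlencode
from urllib.request import Request

ASSERTION_TYPE = "urn:ietf:params:oauth:client-assertion-type:jwt-bearer"


def client_auth(client_id, assertion=None, secret=None):
    """Hypothetical helper: return the client authentication parameters."""
    if (assertion is None) == (secret is None):
        raise ValueError("pass exactly one of assertion and secret")
    if secret is not None:
        # client_secret takes the place of both assertion parameters.
        return {"client_id": client_id, "client_secret": secret}
    return {
        "client_id": client_id,  # Required even with an assertion.
        "client_assertion_type": ASSERTION_TYPE,
        "client_assertion": assertion,
    }


def build_post(url, params):
    """Hypothetical helper: put every parameter in the body, none in the URL."""
    return Request(
        url,
        data=urlencode(params).encode("ascii"),
        # Content-Type matches the body, and no Authorization header is set.
        headers={"Content-Type": "application/x-www-form-urlencoded"},
        method="POST",
    )


# Placeholder values, not real credentials.
request = build_post(
    "https://auth.claude.com/v1/oauth/token",
    client_auth("example-client-id", assertion="header.payload.signature"),
)
```

The same two helpers could serve the PAR, token, and revocation endpoints, with each endpoint’s own parameters merged into `params`.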

### Client assertion claims

A client assertion must contain these claims. The values to match are in your app’s [client authentication settings](https://platform.claude.com/docs/en/manage-claude/oauth-apps/linked-billing/set-up-your-app#set-up-client-authentication).

| Claim | Requirement |
| ----- | ----- |
| `iss` | Your identity provider’s issuer URL, exactly as registered through [Workload Identity Federation](https://platform.claude.com/docs/en/manage-claude/workload-identity-federation) |
| `sub` | Your back end’s subject. If your app’s settings have a subject pattern, the subject must match it. |
| `aud` | Exactly one audience: the value in your app’s settings, not the full URL of the endpoint you call |
| `iat` | The time your identity provider issued the JWT |
| `exp` | The expiry time, no more than your issuer’s [maximum lifetime](https://platform.claude.com/docs/en/manage-claude/wif-reference#jwt-verification) after `iat` (1 hour by default) |

A client assertion’s header and signature must also meet these rules:

* **Algorithm:** `RS256`, `RS384`, `RS512`, `ES256`, `ES384`, `ES512`, `PS256`, `PS384`, or `PS512`, the same list as in the [WIF reference](https://platform.claude.com/docs/en/manage-claude/wif-reference#jwt-verification). `auth.claude.com` rejects any other, including the HMAC algorithms (`HS256`, `HS384`, `HS512`) and `none`.
* **Key ID:** The header’s `kid` must name a key in your JWKS. If that key declares an `alg`, it must be the algorithm that signed the assertion.
* **Your JWKS:** Every signing key must have a `kid`. A key without one makes the whole set unusable.

An assertion’s payload looks like this. Its `aud` is your app’s own **Expected audience**, from the app’s **Client authentication** tab:

```json
{
  "iss": "https://idp.example.com",
  "sub": "workload:prod:claude-integration-backend",
  "aud": "https://auth.claude.com",
  "iat": 1791230000,
  "exp": 1791230300
}
```

`auth.claude.com` accepts any JWT from your identity provider that matches your app’s subject pattern and claim conditions. To narrow which JWTs it accepts, see [Set up client authentication](https://platform.claude.com/docs/en/manage-claude/oauth-apps/linked-billing/set-up-your-app#set-up-client-authentication).
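
To catch a misconfigured identity provider before you send a request, you could check an assertion against these rules locally. This sketch is a debugging aid, not the server’s logic: it doesn’t verify the signature, the subject pattern, or claim conditions. All function names and the `kid` value are hypothetical. It assumes that every key in the JWKS is a signing key.

```python
import base64
import json

ALLOWED_ALGS = {
    "RS256", "RS384", "RS512",
    "ES256", "ES384", "ES512",
    "PS256", "PS384", "PS512",
}


def decode_segment(segment):
    """Decode one base64url JWT segment, restoring the stripped padding."""
    padded = segment + "=" * (-len(segment) % 4)
    return json.loads(base64.urlsafe_b64decode(padded))


def encode_segment(value):
    """Encode a dict as a JWT segment (used only to build the sample)."""
    raw = json.dumps(value).encode()
    return base64.urlsafe_b64encode(raw).rstrip(b"=").decode()


def assertion_problems(token, issuer, audience, jwks, now, max_lifetime=3600):
    """Hypothetical preflight check. It doesn't verify the signature."""
    header_part, payload_part, _signature = token.split(".")
    header, claims = decode_segment(header_part), decode_segment(payload_part)
    problems = []

    if header.get("alg") not in ALLOWED_ALGS:
        problems.append("alg is not allowed")
    # Assumption: every key in the set is a signing key.
    if any("kid" not in key for key in jwks["keys"]):
        problems.append("a JWKS key has no kid")
    keys_by_kid = {key["kid"]: key for key in jwks["keys"] if "kid" in key}
    key = keys_by_kid.get(header.get("kid"))
    if key is None:
        problems.append("kid is not in the JWKS")
    elif "alg" in key and key["alg"] != header.get("alg"):
        problems.append("alg differs from the key's alg")

    if claims.get("iss") != issuer:
        problems.append("iss does not match")
    if not claims.get("sub"):
        problems.append("sub is missing")
    if claims.get("aud") != audience:
        problems.append("aud does not match")

    iat, exp = claims.get("iat"), claims.get("exp")
    if iat is None or exp is None:
        problems.append("iat or exp is missing")
    elif exp - iat > max_lifetime:
        problems.append("lifetime is too long")
    elif exp <= now:
        problems.append("assertion has expired")
    return problems


payload = {
    "iss": "https://idp.example.com",
    "sub": "workload:prod:claude-integration-backend",
    "aud": "https://auth.claude.com",
    "iat": 1791230000,
    "exp": 1791230300,
}
header = {"alg": "ES256", "kid": "example-key"}  # Hypothetical key ID.
sample = f"{encode_segment(header)}.{encode_segment(payload)}.signature"
jwks = {"keys": [{"kid": "example-key", "alg": "ES256"}]}
problems = assertion_problems(
    sample, payload["iss"], payload["aud"], jwks, now=1791230100
)
print(problems)  # []
```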

## Authorization requests

To build the approval flow that uses these values, see [Send the customer to approve](https://platform.claude.com/docs/en/manage-claude/oauth-apps/linked-billing/link-and-bill-a-customer#send-them-to-approve).

### Authorization request parameters

Send these parameters and the ones in [Client authentication](https://platform.claude.com/docs/en/manage-claude/oauth-apps/endpoints-and-parameters#client-authentication) to the PAR endpoint.

| Parameter | Description |
| ----- | ----- |
| `response_type` | The value `code` |
| `client_id` | Your OAuth app’s client ID |
| `redirect_uri` | A URI that exactly matches a registered redirect URI, up to 2,048 characters |
| `scope` | `billing:attribution` or `billing:attribution offline_access`. See [what each scope allows](https://platform.claude.com/docs/en/manage-claude/oauth-apps/endpoints-and-parameters#scopes). |
| `state` | A random, single-use value, up to 2,048 characters, that you check on the callback |
| `code_challenge` | `BASE64URL(SHA256(code_verifier))` without padding, where the `code_verifier` is 43 to 128 characters |
| `code_challenge_method` | The value `S256` |
| `connection_type` | The value `organization_shared`. An administrator approves the connection for a whole organization. |
| `connection_auth_target` | The value `platform`. The connection’s requests route to the owner of the OAuth app. |
| `user_profile_id` | The ID of a user profile in your organization that represents the customer and that isn’t archived |
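
As a minimal sketch, the parameters in this table can be built as follows. The function names and the client ID, redirect URI, and user profile ID are hypothetical. The client assertion parameters are left out and still have to be added to the body.

```python
import base64
import hashlib
import secrets


def code_challenge(code_verifier):
    """Return BASE64URL(SHA256(code_verifier)) without padding."""
    digest = hashlib.sha256(code_verifier.encode("ascii")).digest()
    return base64.urlsafe_b64encode(digest).rstrip(b"=").decode("ascii")


def new_authorization_request(client_id, redirect_uri, user_profile_id, offline=True):
    """Hypothetical helper: return the PAR parameters and the code verifier."""
    # 32 random bytes encode to 43 URL-safe characters, the minimum length.
    verifier = secrets.token_urlsafe(32)
    scope = "billing:attribution offline_access" if offline else "billing:attribution"
    params = {
        "response_type": "code",
        "client_id": client_id,
        "redirect_uri": redirect_uri,
        "scope": scope,
        "state": secrets.token_urlsafe(32),
        "code_challenge": code_challenge(verifier),
        "code_challenge_method": "S256",
        "connection_type": "organization_shared",
        "connection_auth_target": "platform",
        "user_profile_id": user_profile_id,
    }
    return params, verifier


# Placeholder values.
params, verifier = new_authorization_request(
    "example-client-id", "https://app.example.com/callback", "uprof_example"
)
```

Keep `state` and the verifier on your back end: the callback needs the first, and the code exchange needs the second.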

The PAR endpoint returns HTTP 201 with `request_uri` and `expires_in`. Then, send the person’s browser to the authorization endpoint with only these two parameters:

| Parameter | Value |
| ----- | ----- |
| `client_id` | Your OAuth app’s client ID |
| `request_uri` | The value that the PAR endpoint returned |
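
A minimal sketch of this step, assuming that the PAR response body is JSON. The function name, client ID, and sample response values are hypothetical, and the code treats `request_uri` as an opaque string.

```python
import json
from urllib.parse import urlencode

AUTHORIZE_URL = "https://auth.claude.com/oauth/authorize"


def authorization_url(client_id, status, body):
    """Hypothetical helper: turn a PAR response into the browser redirect URL."""
    if status != 201:
        raise RuntimeError(f"PAR request failed with HTTP {status}")
    request_uri = json.loads(body)["request_uri"]  # Assumes a JSON body.
    # Only these two parameters go to the browser.
    query = urlencode({"client_id": client_id, "request_uri": request_uri})
    return f"{AUTHORIZE_URL}?{query}"


# Placeholder response.
sample_body = json.dumps(
    {"request_uri": "urn:ietf:params:oauth:request_uri:example", "expires_in": 600}
)
url = authorization_url("example-client-id", 201, sample_body)
```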

After the person approves, `auth.claude.com` redirects the browser to your `redirect_uri` with these query parameters:

| Parameter | Value |
| ----- | ----- |
| `code` | The authorization code to exchange at the token endpoint |
| `state` | The `state` value that you sent. Check that it matches. |
| `iss` | `https://identity.anthropic.com/users`, which differs from the endpoints’ host. Check that it’s present and matches. |
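
One way to run both checks on the callback is sketched here. It assumes a hypothetical `pending` mapping from each `state` to its code verifier, stored in the session of the person who started the flow. The function name and sample values are also hypothetical.

```python
from urllib.parse import parse_qs, urlencode, urlsplit

EXPECTED_ISS = "https://identity.anthropic.com/users"


def read_callback(url, pending):
    """Hypothetical helper: return the code and its verifier, or raise."""
    params = {key: values[0] for key, values in parse_qs(urlsplit(url).query).items()}
    # A missing iss fails this comparison too.
    if params.get("iss") != EXPECTED_ISS:
        raise ValueError("iss is missing or does not match")
    # pop() removes the entry, so each state value works once.
    verifier = pending.pop(params.get("state"), None)
    if verifier is None:
        raise ValueError("state is unknown or was already used")
    if "code" not in params:
        raise ValueError(f"no code returned: {params.get('error')}")
    return params["code"], verifier


# Placeholder values.
pending = {"example-state": "example-verifier"}
query = urlencode({"code": "example-code", "state": "example-state", "iss": EXPECTED_ISS})
callback = f"https://app.example.com/callback?{query}"
result = read_callback(callback, pending)
print(result)  # ('example-code', 'example-verifier')
```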

### Scopes

| Scope | Description |
| ----- | ----- |
| `billing:attribution` | A connection that lets you bill a customer’s Claude organization for the Claude API requests that the customer directs you to make. Send it alone or with `offline_access`. |
| `offline_access` | Also gives your app a refresh token. On a billing connection, send it only together with `billing:attribution`. |
| `org:billing_attribution` | Deprecated: use `billing:attribution`. See [If you still use the deprecated scope](https://platform.claude.com/docs/en/manage-claude/oauth-apps/linked-billing/set-up-your-app#if-you-still-use-the-deprecated-scope). |

### Redirect URI rules

* Each `redirect_uri` must exactly match a URI registered on your app. There’s no wildcard or prefix matching. The one exception is a local-development URI registered with an asterisk as the port, such as `http://localhost:*/callback`, which matches any port.
* Every redirect URI must use HTTPS and must not contain a fragment. Local-development URIs on `localhost`, `127.0.0.1`, or `[::1]` may use HTTP.
* You can register up to 10 redirect URIs for each app.
* `auth.claude.com` sends errors to your redirect URI only when the `redirect_uri` matches a registered URI. For any other `redirect_uri`, it doesn’t redirect the browser.
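
These rules can be approximated locally, for example in a configuration test. This is a sketch with hypothetical function names, not the server’s matcher. When you register an asterisk as the port, send the real port in `redirect_uri`.

```python
import re

LOCAL_HOST = r"(?:localhost|127\.0\.0\.1|\[::1\])"
LOCAL_HTTP = re.compile(rf"http://{LOCAL_HOST}(?::(?:\*|[0-9]+))?(?:[/?]|$)")
ANY_PORT = re.compile(rf"(https?://{LOCAL_HOST}):\*((?:[/?].*)?)")


def registration_problems(uris):
    """Hypothetical check of the URIs that you plan to register."""
    problems = []
    if len(uris) > 10:
        problems.append("more than 10 redirect URIs")
    for uri in uris:
        if "#" in uri:
            problems.append(f"fragment: {uri}")
        if not (uri.startswith("https://") or LOCAL_HTTP.match(uri)):
            problems.append(f"not HTTPS: {uri}")
    return problems


def matches(registered, candidate):
    """Hypothetical matcher: exact match, except for a local asterisk port."""
    any_port = ANY_PORT.fullmatch(registered)
    if any_port is None:
        return candidate == registered
    origin, rest = any_port.groups()
    # The candidate carries the real port in place of the asterisk.
    pattern = re.escape(origin) + r":[0-9]{1,5}" + re.escape(rest)
    return re.fullmatch(pattern, candidate) is not None


print(matches("http://localhost:*/callback", "http://localhost:8080/callback"))  # True
print(matches("https://app.example.com/cb", "https://app.example.com/cb/"))  # False
```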

## OAuth tokens

### Token request and response

To exchange a code, send these parameters to the [token endpoint](https://platform.claude.com/docs/en/manage-claude/oauth-apps/endpoints-and-parameters#endpoints):

| Parameter | Value |
| ----- | ----- |
| `grant_type` | `authorization_code` |
| `code` | The code from the callback |
| `redirect_uri` | The same `redirect_uri` that you sent in the authorization request |
| `code_verifier` | The PKCE code verifier |
| `client_id`, `client_assertion_type`, `client_assertion` | As in [Client authentication](https://platform.claude.com/docs/en/manage-claude/oauth-apps/endpoints-and-parameters#client-authentication) |

To refresh, send `grant_type` set to `refresh_token`, the `refresh_token`, and the parameters in [Client authentication](https://platform.claude.com/docs/en/manage-claude/oauth-apps/endpoints-and-parameters#client-authentication). Each refresh token works once, and a billing connection has rules of its own: see the next section and [If a refresh fails](https://platform.claude.com/docs/en/manage-claude/oauth-apps/linked-billing/credential-for-each-customer#if-a-refresh-fails).
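
The two request bodies might be built like this. The function names are hypothetical, every value is a placeholder, and `auth` stands for the client authentication parameters.

```python
from urllib.parse import urlencode


def exchange_body(code, redirect_uri, code_verifier, auth):
    """Hypothetical helper: form-encoded body for the code exchange."""
    return urlencode({
        "grant_type": "authorization_code",
        "code": code,
        "redirect_uri": redirect_uri,  # The same value as in the authorization request.
        "code_verifier": code_verifier,
        **auth,
    })


def refresh_body(refresh_token, auth):
    """Hypothetical helper: form-encoded body for a refresh."""
    # No scope parameter: a billing connection's refresh must not send one.
    return urlencode({
        "grant_type": "refresh_token",
        "refresh_token": refresh_token,
        **auth,
    })


# Placeholder values.
auth = {
    "client_id": "example-client-id",
    "client_assertion_type": "urn:ietf:params:oauth:client-assertion-type:jwt-bearer",
    "client_assertion": "header.payload.signature",
}
exchange = exchange_body(
    "example-code", "https://app.example.com/callback", "example-verifier", auth
)
refresh = refresh_body("example-refresh-token", auth)
```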

### OAuth tokens for a billing connection

For a `billing:attribution` connection, a refresh must not send a `scope` parameter. Both grants return these fields, except where the table says otherwise:

| Response field | Value |
| ----- | ----- |
| `access_token` | The connection’s access token |
| `token_type` | `Bearer` |
| `expires_in` | Seconds until the access token expires, at most `3600` |
| `scope` | Always `workspace:inference`, not the scope that you asked for |
| `connection_id` | The connection ID, for example `ocon_01HV9Z`. Only the `authorization_code` grant returns it. |
| `refresh_token` | Returned only when the customer approved `offline_access`. A refresh returns a new one, which replaces the one you sent. |
| `refresh_token_expires_in` | Seconds until `refresh_token` expires. Absent when there’s no `refresh_token`. |
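
Because only the code exchange returns `connection_id` and each refresh replaces the refresh token, the two responses update your stored record differently. In this minimal sketch, the `ConnectionTokens` class, the function names, and the token values are hypothetical.

```python
from dataclasses import dataclass, replace
from typing import Optional


@dataclass(frozen=True)
class ConnectionTokens:
    """Hypothetical record that your back end stores for each connection."""
    connection_id: str
    access_token: str
    refresh_token: Optional[str]


def from_code_exchange(response):
    """Create the record. Only this grant returns connection_id."""
    return ConnectionTokens(
        connection_id=response["connection_id"],
        access_token=response["access_token"],
        # Absent unless the customer approved offline_access.
        refresh_token=response.get("refresh_token"),
    )


def after_refresh(current, response):
    """Keep connection_id and replace both tokens."""
    return replace(
        current,
        access_token=response["access_token"],
        refresh_token=response["refresh_token"],
    )


# Placeholder responses, reduced to the fields that this sketch reads.
tokens = from_code_exchange({
    "connection_id": "ocon_01HV9Z",
    "access_token": "access-1",
    "refresh_token": "refresh-1",
})
tokens = after_refresh(tokens, {"access_token": "access-2", "refresh_token": "refresh-2"})
```

The sketch doesn’t compare `scope` with the requested scope, because the response always says `workspace:inference`.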

The access token authenticates as your app’s [operator service account](https://platform.claude.com/docs/en/manage-claude/oauth-apps/endpoints-and-parameters#terms) in the app’s [default workspace](https://platform.claude.com/docs/en/manage-claude/oauth-apps/linked-billing/set-up-your-app#default-workspace), which is the app’s `connection_token_workspace_id` setting in the API. On `/v1/messages` and `/v1/chat/completions`, a request that uses the token is billed to that connection’s customer. The token works only on the endpoints listed in [Call Claude with a customer’s access token](https://platform.claude.com/docs/en/manage-claude/oauth-apps/linked-billing/credential-for-each-customer#call-claude-with-a-token), and any other endpoint refuses it. To use, refresh, and recover these tokens, see [Use a separate credential for each customer](https://platform.claude.com/docs/en/manage-claude/oauth-apps/linked-billing/credential-for-each-customer).

Each of these events revokes a `billing:attribution` connection’s tokens, the current access token included:

* The customer unlinks, or you do.
* The customer approves a new authorization request with different scopes for the same user profile, and you exchange its code. The new connection replaces the earlier one.
* The workspace that the tokens run in is archived.
* A refresh token is sent again more than 30 seconds after a refresh replaced it.
* You revoke one of the connection’s tokens at the [revocation endpoint](https://platform.claude.com/docs/en/manage-claude/oauth-apps/endpoints-and-parameters#revocation).
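
Because resending a replaced refresh token can revoke the connection’s tokens, it helps to let only one caller refresh a connection at a time. This sketch uses an in-process lock for each connection, which is one option rather than a requirement. The class, the `store` mapping, and the `send_refresh` callable are hypothetical.

```python
import threading


class RefreshCoordinator:
    """Hypothetical helper: serialize refreshes for each connection."""

    def __init__(self, store, send_refresh):
        self._store = store  # connection_id -> current tokens
        self._send_refresh = send_refresh  # Calls the token endpoint.
        self._locks = {}
        self._guard = threading.Lock()

    def refresh(self, connection_id, stale_access_token):
        with self._guard:
            lock = self._locks.setdefault(connection_id, threading.Lock())
        with lock:
            current = self._store[connection_id]
            if current["access_token"] != stale_access_token:
                # Another caller already refreshed, so reuse its result.
                return current["access_token"]
            response = self._send_refresh(current["refresh_token"])
            # Save the new refresh token before releasing the lock.
            self._store[connection_id] = {
                "access_token": response["access_token"],
                "refresh_token": response["refresh_token"],
            }
            return response["access_token"]


sent = []


def fake_send_refresh(refresh_token):
    """Stand-in for the HTTP call that records each token it receives."""
    sent.append(refresh_token)
    return {"access_token": "access-2", "refresh_token": "refresh-2"}


store = {"ocon_01HV9Z": {"access_token": "access-1", "refresh_token": "refresh-1"}}
coordinator = RefreshCoordinator(store, fake_send_refresh)
threads = [
    threading.Thread(target=coordinator.refresh, args=("ocon_01HV9Z", "access-1"))
    for _ in range(8)
]
for thread in threads:
    thread.start()
for thread in threads:
    thread.join()
print(sent)  # ['refresh-1']
```

A back end that runs on several hosts would need a shared lock instead, such as a database row lock. The sketch doesn’t handle a failed refresh.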

### Lifetimes

| Item | Lifetime |
| ----- | ----- |
| `request_uri` from the PAR endpoint | 10 minutes, single use |
| Authorization code | 5 minutes, single use |
| `access_token` | Up to 1 hour |
| `refresh_token` | Up to 1 year from the code exchange. A refresh doesn’t extend it. |

Where a response gives `expires_in` or `refresh_token_expires_in`, read the lifetime from it rather than from this table.
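
A minimal sketch of reading lifetimes from a token response. The function names, the sample values, and the one-minute safety margin are assumptions.

```python
from datetime import datetime, timedelta, timezone


def expiry_times(response, received_at):
    """Hypothetical helper: convert relative lifetimes to absolute times."""
    access = received_at + timedelta(seconds=response["expires_in"])
    seconds = response.get("refresh_token_expires_in")  # Absent without a refresh token.
    refresh = None if seconds is None else received_at + timedelta(seconds=seconds)
    return access, refresh


def needs_refresh(access_expires_at, now, margin=timedelta(minutes=1)):
    """Report whether the token is within the margin (an assumed value) of expiring."""
    return now >= access_expires_at - margin


received_at = datetime(2026, 1, 1, 12, 0, tzinfo=timezone.utc)
access_expires_at, refresh_expires_at = expiry_times(
    {"expires_in": 3600, "refresh_token_expires_in": 86400}, received_at
)
print(access_expires_at.isoformat())  # 2026-01-01T13:00:00+00:00
```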

### Revocation

Send revocation requests to the revocation endpoint, `https://auth.claude.com/v1/oauth/revoke`. Besides tokens, it accepts connection and user profile IDs. To unlink a customer or link them again, see [Manage linked customers](https://platform.claude.com/docs/en/manage-claude/oauth-apps/linked-billing/manage-customers). Send the parameters in [Client authentication](https://platform.claude.com/docs/en/manage-claude/oauth-apps/endpoints-and-parameters#client-authentication) and exactly one of these:

| Parameter | What it ends |
| ----- | ----- |
| `connection_id` | One of your app’s connections, given as an `ocon_` ID |
| `user_profile_id` | All of your app’s connections on one user profile, given as a `uprof_` ID |
| `token` | The connection that an access token or refresh token belongs to, and all of that connection’s tokens |

An access token from a connection approved with the deprecated `org:billing_attribution` scope is an exception: sending it ends only that token. To end that connection, send `connection_id` or `user_profile_id`.

`auth.claude.com` accepts `token_type_hint` and ignores it.

The endpoint returns HTTP 200 and the IDs of the connections that the request ended:

```json
{
  "revoked_connection_ids": ["ocon_01HV9Z"]
}
```

The list is empty in any of these cases, and the response doesn’t say which:

* The token or ID is unknown or belongs to another app.
* The connection has already ended.
* The request ended a token but no connection.

After a connection ends, the Claude API refuses requests that bill that customer with `user_profile_billing_not_authorized`, and the connection’s tokens stop working. An access token from a connection approved with the deprecated scope might instead work until it expires.
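
The request and response rules in this section can be sketched as follows. The function names are hypothetical, and `auth` stands for the client authentication parameters, reduced here to a placeholder client ID.

```python
import json


def revocation_params(auth, connection_id=None, user_profile_id=None, token=None):
    """Hypothetical helper: require exactly one revocation target."""
    targets = {
        "connection_id": connection_id,
        "user_profile_id": user_profile_id,
        "token": token,
    }
    given = {name: value for name, value in targets.items() if value is not None}
    if len(given) != 1:
        raise ValueError("send exactly one of connection_id, user_profile_id, token")
    return {**auth, **given}


def revoked_ids(status, body):
    """Hypothetical helper: return the IDs that the request ended."""
    if status != 200:
        raise RuntimeError(f"revocation failed with HTTP {status}")
    # An empty list isn't an error, and it doesn't say which case applied.
    return json.loads(body)["revoked_connection_ids"]


params = revocation_params({"client_id": "example-client-id"}, connection_id="ocon_01HV9Z")
ended = revoked_ids(200, '{"revoked_connection_ids": ["ocon_01HV9Z"]}')
print(ended)  # ['ocon_01HV9Z']
```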

## Protocol errors

### Errors on the redirect

`auth.claude.com` returns errors as `error`, `error_description`, `state`, and `iss` query parameters on your redirect URI. They are standard OAuth 2.0 errors ([RFC 6749](https://www.rfc-editor.org/rfc/rfc6749)), except `user_profile_already_linked`.

| Error | When |
| ----- | ----- |
| `access_denied` | The person declined or can’t approve this request. See [`access_denied`](https://platform.claude.com/docs/en/manage-claude/oauth-apps/linked-billing/errors#access-denied). |
| `server_error` | `auth.claude.com` failed to process the request. Ask the person to try again. |
| `user_profile_already_linked` | The customer’s organization is already linked to your app through a different user profile, or the user profile is already linked to your app through a different organization. See [`user_profile_already_linked`](https://platform.claude.com/docs/en/manage-claude/oauth-apps/linked-billing/errors#user-profile-already-linked). |

If the `request_uri` has expired or was already used, `auth.claude.com` displays an error page and doesn’t redirect the browser. Start again with a new pushed authorization request.
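
An error redirect carries `state` and `iss`, so a handler can check them before it acts on the error. In this sketch, the function name, the action labels, and the fallback for an unlisted error are assumptions.

```python
from urllib.parse import parse_qs, urlencode, urlsplit

EXPECTED_ISS = "https://identity.anthropic.com/users"

# Hypothetical action labels for your own handlers.
ACTIONS = {
    "access_denied": "show_not_completed",
    "server_error": "ask_to_try_again",
    "user_profile_already_linked": "resolve_existing_link",
}


def redirect_error_action(url, expected_state):
    """Hypothetical helper: return an action label, or None if there is no error."""
    params = {key: values[0] for key, values in parse_qs(urlsplit(url).query).items()}
    if params.get("iss") != EXPECTED_ISS or params.get("state") != expected_state:
        return "reject"  # The redirect doesn't belong to this flow.
    error = params.get("error")
    if error is None:
        return None
    return ACTIONS.get(error, "show_generic_error")  # Assumed fallback.


query = urlencode({"error": "server_error", "state": "example-state", "iss": EXPECTED_ISS})
action = redirect_error_action(f"https://app.example.com/callback?{query}", "example-state")
print(action)  # ask_to_try_again
```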

### Errors from the PAR and token endpoints

These endpoints return a JSON body with `error` and `error_description`.

| Error | When |
| ----- | ----- |
| `invalid_request` | A required parameter is missing or invalid, such as a missing `state`, a missing PKCE challenge, or a `user_profile_id` that isn’t an active user profile in your organization |
| `invalid_client` | The client ID is unknown, or the client assertion failed a check in [Client assertion claims](https://platform.claude.com/docs/en/manage-claude/oauth-apps/endpoints-and-parameters#client-assertion-claims). Your app’s **Client authentication history** in the Claude Console says which check failed. |
| `invalid_scope` | The scope isn’t allowed for this app, a refresh of a billing connection sent a `scope` parameter, or `billing:attribution` was removed from your app. In the last case, a code exchange also uses up the code. |
| `invalid_grant` | At the code exchange: the code expired or was already used, the person who approved has signed out, or the code doesn’t match the `redirect_uri` or `code_verifier`. A mismatch uses up the code. |
| `invalid_grant` | At the code exchange: the customer approved again with the same scopes while their connection has a refresh token. See [If a customer approves again](https://platform.claude.com/docs/en/manage-claude/oauth-apps/linked-billing/link-and-bill-a-customer#if-a-customer-approves-again). |
| `invalid_grant` | On a refresh: see [If a refresh fails](https://platform.claude.com/docs/en/manage-claude/oauth-apps/linked-billing/credential-for-each-customer#if-a-refresh-fails) |
| `unauthorized_client` | Your app isn’t set up for this request. This error doesn’t use up a code or revoke a refresh token. See [`unauthorized_client`](https://platform.claude.com/docs/en/manage-claude/oauth-apps/linked-billing/errors#code-exchange-unauthorized-client) or, for a refresh, [If a refresh fails](https://platform.claude.com/docs/en/manage-claude/oauth-apps/linked-billing/credential-for-each-customer#if-a-refresh-fails). |
| `user_profile_already_linked` | From the token endpoint: between the approval and the exchange, the profile or the organization was linked another way |

Some responses come in another format, which might not be JSON. This happens when `auth.claude.com` rate-limits a request or has an outage, and when a request has an unknown `grant_type` or a parameter that’s too long. Handle a response without a string `error` by its status, using the first row that fits:

| Status | What to do |
| ----- | ----- |
| Any status, on a refresh | Follow [If a refresh fails](https://platform.claude.com/docs/en/manage-claude/oauth-apps/linked-billing/credential-for-each-customer#if-a-refresh-fails). |
| `501` | Anthropic has turned the endpoint off. Don’t retry. |
| `429` or `5xx` | Retry with backoff, and wait at least as long as any `retry-after` header says. Send each retry from your own code: an HTTP client’s automatic retries might not run for such a response. |
| Any other status | Treat it as a fault in the request. |
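
The order of the rows matters, because `501` is also a `5xx` status. This minimal sketch checks them in order for a failed response. The function names, the action labels, and the backoff values (doubling, capped at 60 seconds) are assumptions.

```python
import json
from datetime import datetime, timezone
from email.utils import parsedate_to_datetime


def next_step(status, body, is_refresh=False):
    """Hypothetical helper: classify a failed PAR or token response."""
    try:
        error = json.loads(body).get("error")
    except (ValueError, AttributeError):  # Not JSON, or not a JSON object.
        error = None
    if isinstance(error, str):
        return f"oauth_error:{error}"  # Handle by error code, not by status.
    if is_refresh:
        return "follow_refresh_guidance"
    if status == 501:  # Must come before the 5xx check.
        return "stop"
    if status == 429 or 500 <= status <= 599:
        return "retry"
    return "fix_request"


def retry_delay(attempt, retry_after=None, now=None):
    """Return the seconds to wait, never less than retry-after asks for."""
    backoff = min(2 ** attempt, 60)  # Assumed backoff schedule.
    if retry_after is None:
        return backoff
    if retry_after.isdigit():
        minimum = int(retry_after)
    else:  # HTTP also allows a date in this header.
        now = now or datetime.now(timezone.utc)
        minimum = (parsedate_to_datetime(retry_after) - now).total_seconds()
    return max(backoff, minimum)


print(next_step(503, "<html>unavailable</html>"))  # retry
print(next_step(400, '{"error": "invalid_grant"}'))  # oauth_error:invalid_grant
print(retry_delay(1, "30"))  # 30
```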

### Errors from the revocation endpoint

For most refusals, the revocation endpoint returns HTTP 400 and a JSON body with `error` and `error_description`.

| Error | When |
| ----- | ----- |
| `invalid_request` | A parameter is missing or invalid: none or more than one of `token`, `connection_id`, and `user_profile_id`, a malformed ID, or a credential in the URL query string |
| `invalid_request` | The user profile has too many connections for one request. The request might have ended some of them, so end the rest by sending each `connection_id`. |
| `invalid_client` | `auth.claude.com` couldn’t authenticate your app. Check your client assertion against [Client assertion claims](https://platform.claude.com/docs/en/manage-claude/oauth-apps/endpoints-and-parameters#client-assertion-claims). Your app’s **Client authentication history** doesn’t record this endpoint. |
| `unauthorized_client` | Your app isn’t set up for this request. Contact [Anthropic support](https://support.claude.com/en/articles/9015913-how-to-get-support) or your Anthropic account team if you have one. |

Other refusals carry only a status, and their body might not be JSON. When such a body is JSON, its `error` is an object, not a string:

| Status | When | What to do |
| ----- | ----- | ----- |
| `400` | A parameter is longer than its limit | Correct the request. Don’t retry. |
| `429` | Too many failed requests came from your IP address | Retry with backoff. |
| `500` | `auth.claude.com` failed to process the request | Retry with backoff. If it keeps happening, contact support or your account team. |
| `501` | Anthropic has turned the endpoint off | Don’t retry. Contact support or your account team. |
| `503` | The request didn’t finish, and anything it ended stays ended | Retry with backoff. Use the same parameters and a new client assertion. |

A retry after a `503` finishes the revocation, and its `revoked_connection_ids` list leaves out connections that the earlier request ended. With `connection_id`, you can retry at any time. With `user_profile_id`, retry within a day. After a day, a retry still ends active connections, but it doesn’t revoke what’s left of the connections that the failed request ended, such as their OAuth tokens. To revoke what’s left, send each stored `connection_id`.
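
These retry rules might look like the following sketch. The function names, the `send` and `fresh_auth` callables, the attempt limit, and the backoff values are hypothetical. It assumes that the one-day window starts at the request that failed.

```python
import json
import time
from datetime import timedelta


def revoke_with_retries(send, fresh_auth, target, attempts=5, sleep=time.sleep):
    """Hypothetical helper: retry 429, 500, and 503 with backoff."""
    for attempt in range(attempts):
        if attempt > 0:
            sleep(2 ** attempt)  # Assumed backoff schedule.
        # Same target every time, with a new client assertion.
        status, body = send({**fresh_auth(), **target})
        if status == 200:
            return json.loads(body)["revoked_connection_ids"]
        if status not in (429, 500, 503):
            raise RuntimeError(f"do not retry HTTP {status}")
    raise RuntimeError("revocation did not finish")


def follow_up_targets(user_profile_id, stored_connection_ids, since_failure):
    """Hypothetical helper: list what to send after a 503 on user_profile_id."""
    targets = [{"user_profile_id": user_profile_id}]
    if since_failure > timedelta(days=1):  # Assumed start: the failed request.
        targets += [{"connection_id": cid} for cid in stored_connection_ids]
    return targets


# Stand-ins for the HTTP call and for your identity provider.
responses = iter([(503, ""), (200, '{"revoked_connection_ids": []}')])
assertions = iter(["assertion-1", "assertion-2"])
sent = []


def fake_send(params):
    sent.append(params)
    return next(responses)


ended = revoke_with_retries(
    fake_send,
    lambda: {"client_assertion": next(assertions)},
    {"connection_id": "ocon_01HV9Z"},
    sleep=lambda seconds: None,
)
print(ended)  # []
```

The empty list after the retry is consistent with the first request having ended the connection, so don’t rely on the final list alone to update your records.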

### Billing errors

For the errors that the Claude API returns on requests that bill a customer or use a customer’s access token, see [Linked billing errors](https://platform.claude.com/docs/en/manage-claude/oauth-apps/linked-billing/errors#while-billing).

## Standards

| Standard | Where it applies |
| ----- | ----- |
| [OAuth 2.0 (RFC 6749)](https://www.rfc-editor.org/rfc/rfc6749) | The authorization code flow, the token endpoint, and error responses |
| [PKCE (RFC 7636)](https://www.rfc-editor.org/rfc/rfc7636) | Required with `S256` on every authorization request |
| [Pushed authorization requests (RFC 9126)](https://www.rfc-editor.org/rfc/rfc9126) | Required for Linked billing |
| [Authorization server issuer identification (RFC 9207)](https://www.rfc-editor.org/rfc/rfc9207) | The `iss` parameter on every redirect to your app |
| [Token revocation (RFC 7009)](https://www.rfc-editor.org/rfc/rfc7009) | The revocation endpoint, which also takes connection and user profile IDs |
| [JWT client authentication (RFC 7523)](https://www.rfc-editor.org/rfc/rfc7523) | Client authentication at the PAR, token, and revocation endpoints |

## Terms used on these pages

These meanings apply only to Claude Platform OAuth.

| Term | Meaning |
| ----- | ----- |
| Claude organization | An organization account with Anthropic. Your company has one, and so does each customer that links its organization for billing. |
| Administrator | A member of a Claude organization with the Admin or Billing role |
| OAuth app | The registration in your Claude organization that identifies your product to `auth.claude.com`. It has a client ID, name, logo, homepage, and redirect URIs. |
| Identity provider | The service in your own infrastructure that signs short-lived JWTs for your back end and publishes its public keys as a JSON Web Key Set (JWKS). It’s never Anthropic. |
| Client assertion | A short-lived JWT that your identity provider signs and that your back end sends to authenticate your OAuth app |
| Pushed authorization request (PAR) | A request in which your back end sends the authorization parameters to `auth.claude.com` and gets a `request_uri` to use in the browser redirect |
| Workload Identity Federation | The Claude Console feature where your organization registers your identity provider so that Anthropic accepts JWTs signed with your keys |
| User profile | A record in your own Claude organization that stands for one of your customers |
| Connection | The record of a link to your app, with an ID that starts with `ocon_`. A customer’s connection ties their Claude organization to one of your user profiles. A [sign-in connection](https://platform.claude.com/docs/en/manage-claude/oauth-apps/sign-in-with-claude-connections) ties a person’s Claude account to your app. |
| Service account | A non-human account in your Claude organization. Your app’s operator service account is the one your back end authenticates as to bill a customer. |
| Connection’s OAuth tokens | The access token that `auth.claude.com` returns for a connection and the refresh token it returns with `offline_access`. A customer’s access token can bill only that customer. A sign-in connection’s access token can’t bill anyone. |
