---
title: Link and bill a customer
url: https://platform.claude.com/docs/en/manage-claude/oauth-apps/linked-billing/link-and-bill-a-customer
description: Send a customer to approve your OAuth app, save the connection, and bill Claude API requests to their Claude organization.
featureMetadata:
  status: beta
  betaHeader: user-profiles-billing-2026-10-01
  supportedModels:
    - claude-fable-5-2
    - claude-mythos-5-2
    - claude-fable-5-1
    - claude-mythos-5-1
    - claude-fable-5
    - claude-mythos-5
    - claude-mythos-preview
    - claude-opus-5-6
    - claude-opus-5-5
    - claude-opus-5
    - claude-sonnet-5-6
    - claude-sonnet-5-5
    - claude-sonnet-5
    - claude-haiku-5-5
    - claude-haiku-4-5-20251001
    - claude-opus-4-8
    - claude-opus-4-7
    - claude-opus-4-6
    - claude-sonnet-4-6
    - claude-opus-4-5-20251101
  supportedPlatforms:
    Claude API:
      availability: beta
      note: Only requests that send `billing_policy` need the beta header.
---

<Warning>
  Claude Platform OAuth is a Beta Service: prerelease software provided under your agreement with Anthropic, such as the [Commercial Terms of Service](https://www.anthropic.com/legal/commercial-terms), and the [Service Specific Terms](https://www.anthropic.com/legal/service-specific-terms). Endpoints, parameters, and behavior can change during the beta. It might not be suitable for production use.
</Warning>

This page shows how to build Linked billing into your product. A customer approves your app once, which creates a connection between their Claude organization and one of your user profiles. After that, your back end bills the customer by sending requests as your own [operator service account](https://platform.claude.com/docs/en/manage-claude/oauth-apps/linked-billing/set-up-your-app#service-account) and naming the customer’s [user profile](https://platform.claude.com/docs/en/manage-claude/user-profiles) in them. Try the flow first with a test customer, which is a second organization of your own. For how the feature works and whether it fits your product, see [Linked billing](https://platform.claude.com/docs/en/manage-claude/oauth-apps/linked-billing).

## Before you begin

You need the following:

* **An app set up for Linked billing:** It needs client authentication, an operator service account, and a default workspace: see [Set up your app for Linked billing](https://platform.claude.com/docs/en/manage-claude/oauth-apps/linked-billing/set-up-your-app).
* **A test customer:** A second Claude organization of yours, so that you can check which organization pays. The test customer must pay Anthropic directly, through invoiced billing or [credit that can pay for these requests](https://platform.claude.com/docs/en/manage-claude/oauth-apps/linked-billing#which-credits-can-pay).
* **A test user:** A person with the Admin or Billing role in the test customer’s organization, who approves for it. Until your app is live, only people on its **Test users** list can link it. [Add this person’s Claude email address](https://platform.claude.com/docs/en/manage-claude/oauth-apps/linked-billing/test-and-publish#add-test-users) to that list.

### Sample setup

The samples read these values:

| Samples | What they need | Where it comes from |
| ----- | ----- | ----- |
| SDK and CLI | Your operator service account’s federation settings, in environment variables, including the path to the federation JWT file in `ANTHROPIC_IDENTITY_TOKEN_FILE` | [Construct the SDK client](https://platform.claude.com/docs/en/manage-claude/workload-identity-federation#construct-the-sdk-client) |
| cURL requests to the Claude API | Your service account’s access token, in `ANTHROPIC_AUTH_TOKEN` | [Authenticate from your workload](https://platform.claude.com/docs/en/manage-claude/workload-identity-federation#authenticate-from-your-workload) |
| Requests to `auth.claude.com` | A client assertion: a JWT for your app’s **Expected audience**, in the file that `CLIENT_ASSERTION_FILE` names or in place of `YOUR_CLIENT_ASSERTION_JWT` | Your identity provider |
| All | Your app’s client ID and redirect URI, in place of the sample’s client ID and redirect URI | Your app’s page in the Claude Console |

Set `ANTHROPIC_AUTH_TOKEN` only where the cURL samples run. Where the SDK and CLI samples run, unset both `ANTHROPIC_AUTH_TOKEN` and `ANTHROPIC_API_KEY`, because [each one takes priority over federation](https://platform.claude.com/docs/en/manage-claude/workload-identity-federation#credential-precedence).
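
A startup check can catch a leftover credential before it overrides federation. This is a minimal sketch: the variable names come from this page, but both function names are hypothetical and aren’t part of the SDK.

```python
import os
from collections.abc import Mapping

# Each of these takes priority over federation when it's set.
OVERRIDING_VARIABLES = ("ANTHROPIC_API_KEY", "ANTHROPIC_AUTH_TOKEN")


def find_overriding_credentials(env: Mapping[str, str]) -> list[str]:
    """Hypothetical helper: list the overriding variables that are present in env."""
    return [name for name in OVERRIDING_VARIABLES if name in env]


def require_federation(env: Mapping[str, str] = os.environ) -> None:
    """Hypothetical startup check: stop if federation would be overridden."""
    found = find_overriding_credentials(env)
    if found:
        raise RuntimeError(f"Unset before starting: {', '.join(found)}")
```

Call `require_federation()` once, before you construct the SDK client.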

The client assertion and the federation JWT usually need different audiences, so keep them in separate files: see [when the two audiences differ](https://platform.claude.com/docs/en/manage-claude/oauth-apps/linked-billing/link-and-bill-a-customer#if-the-audiences-differ). The samples that use `CLIENT_ASSERTION_FILE` reread the file for each request, because the JWT in it rotates.
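
To check which audience each file holds, you can read the JWT’s `aud` claim. This sketch assumes a signed JWT in the usual three-part compact form, and both function names are hypothetical. It doesn’t verify the signature, so use it only for debugging.

```python
import base64
import json
import os
from pathlib import Path


def read_client_assertion() -> str:
    """Hypothetical helper: read the file on every call, because the JWT rotates."""
    return Path(os.environ["CLIENT_ASSERTION_FILE"]).read_text().strip()


def unverified_audiences(jwt: str) -> list[str]:
    """Hypothetical helper: return the aud claim without checking the signature."""
    payload = jwt.split(".")[1]  # assumes header.payload.signature
    payload += "=" * (-len(payload) % 4)  # restore the padding that JWTs omit
    audience = json.loads(base64.urlsafe_b64decode(payload)).get("aud", [])
    # The aud claim can be one string or a list of strings.
    return [audience] if isinstance(audience, str) else list(audience)
```

The result of `unverified_audiences(read_client_assertion())` should include your app’s **Expected audience**.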

## Choose the user profile

A [user profile](https://platform.claude.com/docs/en/manage-claude/user-profiles) is a record in your own organization that stands for one of your customers. A request that bills the customer carries the profile’s ID, which tells Anthropic whom to bill. You can link a profile that you already have, unless it’s archived, and linking doesn’t change its ID or usage history.

Within one app, a customer’s Claude organization can link to only one of your profiles, and a profile can link to only one organization. Decide which profile stands for which organization before you link your first customer. The organization is the one that your customer selects when they approve, so ask them how their teams use Claude organizations:

* **Several teams share one Claude organization:** Use one profile for all of the teams.
* **Each team has its own Claude organization:** Use one profile for each organization.

If the customer selects an organization that’s already linked to another of your profiles, the approval is refused: see [`user_profile_already_linked` in Linked billing errors](https://platform.claude.com/docs/en/manage-claude/oauth-apps/linked-billing/errors#user-profile-already-linked).
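
One way to plan the mapping is to group a customer’s teams by the Claude organization that they use, and to give each group one profile. In this sketch, the function name and the team and organization labels are hypothetical: they stand for what the customer tells you, not for values from the Claude API.

```python
from collections import defaultdict


def plan_profiles(organization_by_team: dict[str, str]) -> dict[str, list[str]]:
    """Hypothetical helper: each key in the result needs exactly one user profile."""
    teams_by_organization: defaultdict[str, list[str]] = defaultdict(list)
    for team, organization in organization_by_team.items():
        teams_by_organization[organization].append(team)
    return dict(teams_by_organization)


# Hypothetical customer: two teams share an organization, and one team has its own.
plan = plan_profiles({"search": "org-a", "support": "org-a", "research": "org-b"})
print(len(plan))  # 2
```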

Two cases change the profile that you create: [If you have a profile for each person](https://platform.claude.com/docs/en/manage-claude/oauth-apps/linked-billing/link-and-bill-a-customer#if-you-have-a-profile-for-each-person) and [If you resell API access](https://platform.claude.com/docs/en/manage-claude/oauth-apps/linked-billing/link-and-bill-a-customer#if-you-resell-api-access).

## Link the customer

<Frame>
  ![Sequence diagram: the customer approves at auth.claude.com, then your back end gets a connection and OAuth tokens](https://platform.claude.com/docs/images/linked-billing-link-flow.svg)

  Three participants side by side: the customer's browser, your back end, and auth.claude.com, with time running down. Step 1: your back end creates the user profile once and stores its ID. Step 2: the person clicks the link button, and the browser sends the click to your back end. Your back end sends a pushed authorization request to auth.claude.com, gets back a request\_uri, and redirects the browser to the approval page. In the browser, the person signs in to auth.claude.com, selects the organization, and approves. Step 3: auth.claude.com redirects the browser back with a code, and the browser delivers the code to your back end. Your back end checks state and iss, sends the code to auth.claude.com in the code exchange, and gets back the connection ID and OAuth tokens, which it stores.
</Frame>

### Create the user profile

Create one user profile for each Claude organization that will link, as you mapped them in [Choose the user profile](https://platform.claude.com/docs/en/manage-claude/oauth-apps/linked-billing/link-and-bill-a-customer#choose-the-user-profile). Skip this step for a profile that you already have. Send a name and your own ID for the customer (`reference_id`). Create the profile once, and store its ID with the customer’s record: each create request makes a new profile, even with the same `reference_id`.

If Anthropic has [limited your organization to billing customers](https://platform.claude.com/docs/en/manage-claude/oauth-apps/linked-billing#limited-to-billing-customers), also send `"access_type": "passthrough"`, which the samples leave out. Without it, you can’t bill the profile. For a profile that you already have, [update its `access_type`](https://platform.claude.com/docs/en/manage-claude/user-profiles/manage-profiles#update-a-profile) instead.

<CodeGroup>
  ```bash cURL
  curl https://api.anthropic.com/v1/user_profiles \
    -H "authorization: Bearer $ANTHROPIC_AUTH_TOKEN" \
    -H "anthropic-version: 2026-10-21" \
    -H "content-type: application/json" \
    -d '{
      "name": "Example Customer Inc.",
      "external_user_details": {"reference_id": "cust_2abc3def"}
    }'
  ```

  ```bash CLI
  ant user-profiles create \
    --name "Example Customer Inc." \
    --external-user-details.reference-id cust_2abc3def
  ```

  ```python Python
  import anthropic

  client = anthropic.Anthropic()

  profile = client.user_profiles.create(
      name="Example Customer Inc.",
      external_user_details={"reference_id": "cust_2abc3def"},
  )

  print(profile.id)
  ```

  ```typescript TypeScript
  import Anthropic from "@anthropic-ai/sdk";

  const client = new Anthropic();

  const profile = await client.userProfiles.create({
    name: "Example Customer Inc.",
    external_user_details: { reference_id: "cust_2abc3def" }
  });

  console.log(profile.id);
  ```

  ```csharp C#
  using Anthropic;

  AnthropicClient client = new();

  var profile = await client.UserProfiles.Create(
      new()
      {
          Name = "Example Customer Inc.",
          ExternalUserDetails = new() { ReferenceID = "cust_2abc3def" },
      }
  );

  Console.WriteLine(profile.ID);
  ```

  ```go Go
  package main

  import (
  	"context"
  	"fmt"
  	"log"

  	"github.com/anthropics/anthropic-sdk-go/v2"
  )

  func main() {
  	client := anthropic.NewClient()

  	profile, err := client.UserProfiles.New(context.Background(), anthropic.UserProfileNewParams{
  		Name: anthropic.String("Example Customer Inc."),
  		ExternalUserDetails: anthropic.UserProfileExternalUserDetailsParams{
  			ReferenceID: anthropic.String("cust_2abc3def"),
  		},
  	})
  	if err != nil {
  		log.Fatal(err)
  	}

  	fmt.Println(profile.ID)
  }
  ```

  ```java Java
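  import com.anthropic.client.AnthropicClient;
  import com.anthropic.client.okhttp.AnthropicOkHttpClient;
  import com.anthropic.models.userprofiles.UserProfileCreateParams;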
  import com.anthropic.models.userprofiles.UserProfileExternalUserDetailsParams;

  void main() {
      AnthropicClient client = AnthropicOkHttpClient.fromEnv();

      var params = UserProfileCreateParams.builder()
          .name("Example Customer Inc.")
          .externalUserDetails(UserProfileExternalUserDetailsParams.builder()
              .referenceId("cust_2abc3def")
              .build())
          .build();
      var profile = client.userProfiles().create(params);

      IO.println(profile.id());
  }
  ```

  ```php PHP
  use Anthropic\Client;

  $client = new Client();

  $profile = $client->userProfiles->create(
      name: 'Example Customer Inc.',
      externalUserDetails: ['referenceID' => 'cust_2abc3def'],
  );

  echo $profile->id, PHP_EOL;
  ```

  ```ruby Ruby
  require "anthropic"

  client = Anthropic::Client.new

  profile = client.user_profiles.create(
    name: "Example Customer Inc.",
    external_user_details: { reference_id: "cust_2abc3def" }
  )

  puts(profile.id)
  ```

  ```rust Rust
  use anthropic::{
      Client,
      types::user_profiles::{UserProfileCreateParams, UserProfileExternalUserDetailsParams},
  };

  #[tokio::main]
  async fn main() -> anthropic::Result<()> {
      let client = Client::from_env()?;

      let details = UserProfileExternalUserDetailsParams::new().reference_id("cust_2abc3def");
      let params = UserProfileCreateParams::new()
          .name("Example Customer Inc.")
          .external_user_details(details);
      let profile = client.user_profiles().create(params).await?;

      println!("{}", profile.id);
      Ok(())
  }
  ```
</CodeGroup>

The response holds the profile’s `id`, such as `uprof_01HV9Z`.
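
Because each create request makes a new profile, look for a stored ID before you create one. This is a minimal sketch that assumes SQLite as the store. The `customer_profiles` table, the function name, and the `create_profile` and `passthrough` parameters are hypothetical.

```python
import sqlite3
from collections.abc import Callable

# Hypothetical table: one stored profile ID for each of your customer IDs.
SCHEMA = """CREATE TABLE IF NOT EXISTS customer_profiles (
    reference_id TEXT PRIMARY KEY,
    profile_id TEXT NOT NULL
)"""


def get_or_create_profile_id(
    db: sqlite3.Connection,
    reference_id: str,
    name: str,
    create_profile: Callable[[dict], str],  # sends the request and returns the new ID
    passthrough: bool = False,  # True if you're limited to billing customers
) -> str:
    db.execute(SCHEMA)
    row = db.execute(
        "SELECT profile_id FROM customer_profiles WHERE reference_id = ?",
        (reference_id,),
    ).fetchone()
    if row is not None:
        return row[0]  # reuse the stored profile instead of making another one

    body = {"name": name, "external_user_details": {"reference_id": reference_id}}
    if passthrough:
        body["access_type"] = "passthrough"
    profile_id = create_profile(body)

    with db:  # commits the insert
        db.execute(
            "INSERT INTO customer_profiles (reference_id, profile_id) VALUES (?, ?)",
            (reference_id, profile_id),
        )
    return profile_id
```

With the Python SDK, `create_profile` could be `lambda body: client.user_profiles.create(**body).id`, assuming that the method takes each body field as a keyword argument. The sketch doesn’t lock, so two calls at the same time for one customer could still create two profiles: serialize them for each customer.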

### Send the customer to approve

Add a [Link your Claude organization button](https://platform.claude.com/docs/en/manage-claude/oauth-apps/buttons#linked-billing) to your product, where your customers manage billing or integrations. Its HTML, colors, and logo are ready to copy.

The approval page offers only the organizations of the signed-in Claude account, and the organization that the customer selects is the one that pays. For what to show beside the button, see [What to tell your customers](https://platform.claude.com/docs/en/manage-claude/oauth-apps/linked-billing/link-and-bill-a-customer#what-to-tell-your-customers).

When the customer clicks the button, do these three things in your back end:

1. **Create a `state` value and a PKCE code verifier.** The verifier is a random secret that proves your back end started this approval. Store both values on your back end, tied to the browser session and the customer’s record.
2. **Send a pushed authorization request** to `auth.claude.com`, which passes the approval’s details from your back end instead of through the browser.
3. **Redirect the browser** to `https://auth.claude.com/oauth/authorize` with your `client_id` and the `request_uri` from the response. A `request_uri` works once and expires after 10 minutes, so send a new pushed authorization request for each click.

No SDK covers `auth.claude.com`, so the samples for these steps call it over HTTP:

<CodeGroup exclude="shell:CLI">
  ```bash cURL
  curl https://auth.claude.com/v1/oauth/par \
    -H "content-type: application/json" \
    -d @- <<'JSON'
  {
    "response_type": "code",
    "client_id": "clid_01ABcDeFgHiJkLmNoPqRsTuV",
    "redirect_uri": "https://app.example.com/claude/billing/callback",
    "scope": "billing:attribution",
    "connection_type": "organization_shared",
    "connection_auth_target": "platform",
    "user_profile_id": "uprof_01HV9Z",
    "state": "RANDOM_STATE",
    "code_challenge": "BASE64URL_SHA256_OF_VERIFIER",
    "code_challenge_method": "S256",
    "client_assertion_type": "urn:ietf:params:oauth:client-assertion-type:jwt-bearer",
    "client_assertion": "YOUR_CLIENT_ASSERTION_JWT"
  }
  JSON
  ```

  <CodeGroupItem language="CLI">
    The `ant` CLI has no command for `auth.claude.com`. Send the request with cURL or in your application’s language.
  </CodeGroupItem>

  ```python Python
  import base64
  import hashlib
  import os
  import secrets
  from pathlib import Path
  from urllib.parse import urlencode

  import httpx2  # comes with the Anthropic SDK

  CLIENT_ID = "clid_01ABcDeFgHiJkLmNoPqRsTuV"


  def push_authorization_request(user_profile_id: str) -> dict[str, str]:
      state = secrets.token_urlsafe(32)
      code_verifier = secrets.token_urlsafe(64)
      digest = hashlib.sha256(code_verifier.encode()).digest()
      assertion_file = Path(os.environ["CLIENT_ASSERTION_FILE"])

      response = httpx2.post(
          "https://auth.claude.com/v1/oauth/par",
          json={
              "response_type": "code",
              "client_id": CLIENT_ID,
              "redirect_uri": "https://app.example.com/claude/billing/callback",
              "scope": "billing:attribution",
              "connection_type": "organization_shared",
              "connection_auth_target": "platform",
              "user_profile_id": user_profile_id,
              "state": state,
              "code_challenge": base64.urlsafe_b64encode(digest).rstrip(b"=").decode(),
              "code_challenge_method": "S256",
              "client_assertion_type": "urn:ietf:params:oauth:client-assertion-type:jwt-bearer",
              "client_assertion": assertion_file.read_text().strip(),
          },
          timeout=10,
      )
      if not response.is_success:
          raise RuntimeError(f"Request failed: {response.status_code} {response.text}")

      query = {"client_id": CLIENT_ID, "request_uri": response.json()["request_uri"]}
      return {
          "approval_url": f"https://auth.claude.com/oauth/authorize?{urlencode(query)}",
          "state": state,
          "code_verifier": code_verifier,
      }
  ```

  ```typescript TypeScript
  import { createHash, randomBytes } from "node:crypto";
  import { readFile } from "node:fs/promises";

  const CLIENT_ID = "clid_01ABcDeFgHiJkLmNoPqRsTuV";

  async function pushAuthorizationRequest(userProfileId: string) {
    const state = randomBytes(32).toString("base64url");
    const codeVerifier = randomBytes(64).toString("base64url");
    const jwt = await readFile(process.env.CLIENT_ASSERTION_FILE!, "utf8");

    const response = await fetch("https://auth.claude.com/v1/oauth/par", {
      method: "POST",
      redirect: "error",
      signal: AbortSignal.timeout(10_000),
      headers: { "content-type": "application/json" },
      body: JSON.stringify({
        response_type: "code",
        client_id: CLIENT_ID,
        redirect_uri: "https://app.example.com/claude/billing/callback",
        scope: "billing:attribution",
        connection_type: "organization_shared",
        connection_auth_target: "platform",
        user_profile_id: userProfileId,
        state,
        code_challenge: createHash("sha256").update(codeVerifier).digest("base64url"),
        code_challenge_method: "S256",
        client_assertion_type: "urn:ietf:params:oauth:client-assertion-type:jwt-bearer",
        client_assertion: jwt.trim()
      })
    });
    if (!response.ok) {
      throw new Error(`Request failed: ${response.status} ${await response.text()}`);
    }

    const { request_uri } = (await response.json()) as { request_uri: string };
    const query = new URLSearchParams({ client_id: CLIENT_ID, request_uri });
    return {
      approvalUrl: `https://auth.claude.com/oauth/authorize?${query}`,
      state,
      codeVerifier
    };
  }
  ```

  ```csharp C#
  using System.Buffers.Text; // Base64Url ships with .NET 9 and later
  using System.Net.Http.Json;
  using System.Security.Cryptography;
  using System.Text;
  using System.Text.Json;

  const string ClientId = "clid_01ABcDeFgHiJkLmNoPqRsTuV";
  using var http = new HttpClient { Timeout = TimeSpan.FromSeconds(10) };

  async Task<(string ApprovalUrl, string State, string CodeVerifier)> PushAuthorizationRequest(
      string userProfileId
  )
  {
      var state = Base64Url.EncodeToString(RandomNumberGenerator.GetBytes(32));
      var codeVerifier = Base64Url.EncodeToString(RandomNumberGenerator.GetBytes(64));
      var digest = SHA256.HashData(Encoding.ASCII.GetBytes(codeVerifier));
      var assertionFile = Environment.GetEnvironmentVariable("CLIENT_ASSERTION_FILE")!;
      var jwt = await File.ReadAllTextAsync(assertionFile);

      using var response = await http.PostAsJsonAsync(
          "https://auth.claude.com/v1/oauth/par",
          new Dictionary<string, string>
          {
              ["response_type"] = "code",
              ["client_id"] = ClientId,
              ["redirect_uri"] = "https://app.example.com/claude/billing/callback",
              ["scope"] = "billing:attribution",
              ["connection_type"] = "organization_shared",
              ["connection_auth_target"] = "platform",
              ["user_profile_id"] = userProfileId,
              ["state"] = state,
              ["code_challenge"] = Base64Url.EncodeToString(digest),
              ["code_challenge_method"] = "S256",
              ["client_assertion_type"] = "urn:ietf:params:oauth:client-assertion-type:jwt-bearer",
              ["client_assertion"] = jwt.Trim(),
          }
      );
      if (!response.IsSuccessStatusCode)
      {
          var details = await response.Content.ReadAsStringAsync();
          throw new HttpRequestException($"Request failed: {(int)response.StatusCode} {details}");
      }

      var result = await response.Content.ReadFromJsonAsync<JsonElement>();
      var requestUri = Uri.EscapeDataString(result.GetProperty("request_uri").GetString()!);
      var query = $"client_id={ClientId}&request_uri={requestUri}";
      return ($"https://auth.claude.com/oauth/authorize?{query}", state, codeVerifier);
  }
  ```

  ```go Go
  import (
  	"bytes"
  	"crypto/rand"
  	"crypto/sha256"
  	"encoding/base64"
  	"encoding/json"
  	"fmt"
  	"io"
  	"net/http"
  	"net/url"
  	"os"
  	"strings"
  	"time"
  )

  const clientID = "clid_01ABcDeFgHiJkLmNoPqRsTuV"

  var httpClient = &http.Client{Timeout: 10 * time.Second}

  type approval struct{ URL, State, CodeVerifier string }

  func pushAuthorizationRequest(userProfileID string) (*approval, error) {
  	state := rand.Text() // rand.Text needs Go 1.24 or later
  	codeVerifier := rand.Text() + rand.Text() // PKCE needs at least 43 characters
  	digest := sha256.Sum256([]byte(codeVerifier))
  	jwt, err := os.ReadFile(os.Getenv("CLIENT_ASSERTION_FILE"))
  	if err != nil {
  		return nil, err
  	}

  	body, err := json.Marshal(map[string]string{
  		"response_type":          "code",
  		"client_id":              clientID,
  		"redirect_uri":           "https://app.example.com/claude/billing/callback",
  		"scope":                  "billing:attribution",
  		"connection_type":        "organization_shared",
  		"connection_auth_target": "platform",
  		"user_profile_id":        userProfileID,
  		"state":                  state,
  		"code_challenge":         base64.RawURLEncoding.EncodeToString(digest[:]),
  		"code_challenge_method":  "S256",
  		"client_assertion_type":  "urn:ietf:params:oauth:client-assertion-type:jwt-bearer",
  		"client_assertion":       strings.TrimSpace(string(jwt)),
  	})
  	if err != nil {
  		return nil, err
  	}

  	endpoint := "https://auth.claude.com/v1/oauth/par"
  	response, err := httpClient.Post(endpoint, "application/json", bytes.NewReader(body))
  	if err != nil {
  		return nil, err
  	}
  	defer response.Body.Close()
  	if response.StatusCode/100 != 2 {
  		details, _ := io.ReadAll(response.Body)
  		return nil, fmt.Errorf("request failed: %d %s", response.StatusCode, details)
  	}

  	var result struct {
  		RequestURI string `json:"request_uri"`
  	}
  	if err := json.NewDecoder(response.Body).Decode(&result); err != nil {
  		return nil, err
  	}
  	query := url.Values{"client_id": {clientID}, "request_uri": {result.RequestURI}}
  	approvalURL := "https://auth.claude.com/oauth/authorize?" + query.Encode()
  	return &approval{approvalURL, state, codeVerifier}, nil
  }
  ```

  ```java Java
  import module java.base;
  import module java.net.http;
  import com.fasterxml.jackson.databind.ObjectMapper; // Jackson comes with the Anthropic SDK

  static final String CLIENT_ID = "clid_01ABcDeFgHiJkLmNoPqRsTuV";
  static final Base64.Encoder BASE64_URL = Base64.getUrlEncoder().withoutPadding();
  final HttpClient http = HttpClient.newHttpClient();
  final ObjectMapper mapper = new ObjectMapper();

  record Approval(String url, String state, String codeVerifier) {}

  String randomValue(int size) {
      var bytes = new byte[size];
      new SecureRandom().nextBytes(bytes);
      return BASE64_URL.encodeToString(bytes);
  }

  Approval pushAuthorizationRequest(String userProfileId) throws Exception {
      var state = randomValue(32);
      var codeVerifier = randomValue(64);
      var digest = MessageDigest.getInstance("SHA-256")
          .digest(codeVerifier.getBytes(StandardCharsets.US_ASCII));
      var jwt = Files.readString(Path.of(System.getenv("CLIENT_ASSERTION_FILE")));

      var body = mapper.createObjectNode()
          .put("response_type", "code")
          .put("client_id", CLIENT_ID)
          .put("redirect_uri", "https://app.example.com/claude/billing/callback")
          .put("scope", "billing:attribution")
          .put("connection_type", "organization_shared")
          .put("connection_auth_target", "platform")
          .put("user_profile_id", userProfileId)
          .put("state", state)
          .put("code_challenge", BASE64_URL.encodeToString(digest))
          .put("code_challenge_method", "S256")
          .put("client_assertion_type", "urn:ietf:params:oauth:client-assertion-type:jwt-bearer")
          .put("client_assertion", jwt.strip());

      var request = HttpRequest.newBuilder(URI.create("https://auth.claude.com/v1/oauth/par"))
          .header("content-type", "application/json")
          .timeout(Duration.ofSeconds(10))
          .POST(HttpRequest.BodyPublishers.ofString(body.toString()))
          .build();
      var response = http.send(request, HttpResponse.BodyHandlers.ofString());
      if (response.statusCode() / 100 != 2) {
          throw new IOException("Request failed: " + response.statusCode() + " " + response.body());
      }

      var requestUri = mapper.readTree(response.body()).get("request_uri").asText();
      var query = "client_id=%s&request_uri=%s"
          .formatted(CLIENT_ID, URLEncoder.encode(requestUri, StandardCharsets.UTF_8));
      return new Approval("https://auth.claude.com/oauth/authorize?" + query, state, codeVerifier);
  }
  ```

  ```php PHP
  const CLIENT_ID = 'clid_01ABcDeFgHiJkLmNoPqRsTuV';

  function base64Url(string $bytes): string
  {
      return rtrim(strtr(base64_encode($bytes), '+/', '-_'), '=');
  }

  /** @return array{approvalUrl: string, state: string, codeVerifier: string} */
  function pushAuthorizationRequest(string $userProfileId): array
  {
      $state = base64Url(random_bytes(32));
      $codeVerifier = base64Url(random_bytes(64));
      $jwt = file_get_contents((string) getenv('CLIENT_ASSERTION_FILE'))
          ?: throw new \RuntimeException('Cannot read the client assertion file');

      $body = json_encode([
          'response_type' => 'code',
          'client_id' => CLIENT_ID,
          'redirect_uri' => 'https://app.example.com/claude/billing/callback',
          'scope' => 'billing:attribution',
          'connection_type' => 'organization_shared',
          'connection_auth_target' => 'platform',
          'user_profile_id' => $userProfileId,
          'state' => $state,
          'code_challenge' => base64Url(hash('sha256', $codeVerifier, binary: true)),
          'code_challenge_method' => 'S256',
          'client_assertion_type' => 'urn:ietf:params:oauth:client-assertion-type:jwt-bearer',
          'client_assertion' => trim($jwt),
      ], JSON_THROW_ON_ERROR);

      $context = stream_context_create(['http' => [
          'method' => 'POST',
          'header' => 'content-type: application/json',
          'content' => $body,
          'timeout' => 10,
          'ignore_errors' => true, // keep the body of an error response
      ]]);
      $response = file_get_contents('https://auth.claude.com/v1/oauth/par', context: $context);
      $status = http_get_last_response_headers()[0] ?? ''; // needs PHP 8.4 or later
      if ($response === false || !preg_match('{^HTTP/\S+ 2}', $status)) {
          throw new \RuntimeException("Request failed: {$status} {$response}");
      }

      /** @var array{request_uri: string} $result */
      $result = json_decode($response, associative: true, flags: JSON_THROW_ON_ERROR);
      $query = http_build_query(['client_id' => CLIENT_ID, 'request_uri' => $result['request_uri']]);

      return [
          'approvalUrl' => "https://auth.claude.com/oauth/authorize?{$query}",
          'state' => $state,
          'codeVerifier' => $codeVerifier,
      ];
  }
  ```

  ```ruby Ruby
  require "base64"
  require "digest"
  require "json"
  require "net/http"
  require "securerandom"

  CLIENT_ID = "clid_01ABcDeFgHiJkLmNoPqRsTuV"

  def push_authorization_request(user_profile_id)
    state = SecureRandom.urlsafe_base64(32)
    code_verifier = SecureRandom.urlsafe_base64(64)
    digest = Digest::SHA256.digest(code_verifier)
    jwt = File.read(ENV.fetch("CLIENT_ASSERTION_FILE"))

    body = {
      response_type: "code",
      client_id: CLIENT_ID,
      redirect_uri: "https://app.example.com/claude/billing/callback",
      scope: "billing:attribution",
      connection_type: "organization_shared",
      connection_auth_target: "platform",
      user_profile_id:,
      state:,
      code_challenge: Base64.urlsafe_encode64(digest, padding: false),
      code_challenge_method: "S256",
      client_assertion_type: "urn:ietf:params:oauth:client-assertion-type:jwt-bearer",
      client_assertion: jwt.strip
    }
    response = Net::HTTP.start("auth.claude.com", 443, use_ssl: true, read_timeout: 10) do |http|
      http.post("/v1/oauth/par", body.to_json, "content-type" => "application/json")
    end
    unless response.is_a?(Net::HTTPSuccess)
      raise "Request failed: #{response.code} #{response.body}"
    end

    request_uri = JSON.parse(response.body).fetch("request_uri")
    query = URI.encode_www_form(client_id: CLIENT_ID, request_uri:)
    { approval_url: "https://auth.claude.com/oauth/authorize?#{query}", state:, code_verifier: }
  end
  ```

  ```rust Rust
  // cargo add anyhow base64 rand serde_json sha2
  // cargo add reqwest --features json
  // cargo add tokio --features fs
  use std::{env, time::Duration};

  use anyhow::{Context, Result, ensure};
  use base64::prelude::*;
  use reqwest::Url;
  use serde_json::{Value, json};
  use sha2::{Digest, Sha256};
  use tokio::fs;

  const CLIENT_ID: &str = "clid_01ABcDeFgHiJkLmNoPqRsTuV";

  struct AuthorizationRequest {
      approval_url: Url,
      state: String,
      code_verifier: String,
  }

  async fn push_authorization_request(user_profile_id: &str) -> Result<AuthorizationRequest> {
      let state = BASE64_URL_SAFE_NO_PAD.encode(rand::random::<[u8; 32]>());
      let code_verifier = BASE64_URL_SAFE_NO_PAD.encode(rand::random::<[u8; 64]>());
      let assertion = fs::read_to_string(env::var("CLIENT_ASSERTION_FILE")?).await?;

      let request = json!({
          "response_type": "code",
          "client_id": CLIENT_ID,
          "redirect_uri": "https://app.example.com/claude/billing/callback",
          "scope": "billing:attribution",
          "connection_type": "organization_shared",
          "connection_auth_target": "platform",
          "user_profile_id": user_profile_id,
          "state": state,
          "code_challenge": BASE64_URL_SAFE_NO_PAD.encode(Sha256::digest(&code_verifier)),
          "code_challenge_method": "S256",
          "client_assertion_type": "urn:ietf:params:oauth:client-assertion-type:jwt-bearer",
          "client_assertion": assertion.trim(),
      });
      let http = reqwest::Client::builder()
          .redirect(reqwest::redirect::Policy::none())
          .build()?;
      let response = http
          .post("https://auth.claude.com/v1/oauth/par")
          .json(&request)
          .timeout(Duration::from_secs(10))
          .send()
          .await?;
      let status = response.status();
      ensure!(
          status.is_success(),
          "Request failed: {status} {}",
          response.text().await?
      );

      let body: Value = response.json().await?;
      let request_uri = body["request_uri"].as_str().context("no request_uri")?;
      let query = [("client_id", CLIENT_ID), ("request_uri", request_uri)];
      Ok(AuthorizationRequest {
          approval_url: Url::parse_with_params("https://auth.claude.com/oauth/authorize", query)?,
          state,
          code_verifier,
      })
  }
  ```
</CodeGroup>
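
The samples return the `state` and the code verifier, and leave storing them to you. This sketch keeps them in memory, keyed by session ID, and hands each entry out once. The class names, the fields, and the 30-minute lifetime are assumptions. A back end with more than one process would need a shared store instead.

```python
import time
from collections.abc import Callable
from dataclasses import dataclass
from typing import Optional

MAX_AGE_SECONDS = 30 * 60  # assumption: choose a lifetime that fits your product


@dataclass(frozen=True)
class PendingApproval:
    """Hypothetical record of one click on the link button."""

    customer_id: str
    state: str
    code_verifier: str
    created_at: float


class PendingApprovals:
    """Hypothetical in-memory store, tied to the browser session."""

    def __init__(self, clock: Callable[[], float] = time.monotonic) -> None:
        self._clock = clock
        self._by_session: dict[str, PendingApproval] = {}

    def save(self, session_id: str, customer_id: str, state: str, code_verifier: str) -> None:
        # A new click replaces the earlier attempt from the same session.
        self._by_session[session_id] = PendingApproval(
            customer_id, state, code_verifier, self._clock()
        )

    def take(self, session_id: str) -> Optional[PendingApproval]:
        # Removing the entry means that a replayed callback finds nothing.
        pending = self._by_session.pop(session_id, None)
        if pending is None or self._clock() - pending.created_at > MAX_AGE_SECONDS:
            return None
        return pending
```

Call `save` before you redirect the browser, and call `take` when the callback arrives.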

The pushed authorization request carries your client ID and a client assertion, the customer’s user profile ID, and the scope. It also carries your registered redirect URI, the `state`, and a code challenge made from the verifier. `connection_type` and `connection_auth_target` mark it as a Linked billing request. For each field and its value, see [OAuth endpoints and parameters](https://platform.claude.com/docs/en/manage-claude/oauth-apps/endpoints-and-parameters#authorization-requests).
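
With `S256`, the code challenge is the SHA-256 hash of the verifier, encoded as base64url without padding. This sketch isolates that step so that you can fill in `BASE64URL_SHA256_OF_VERIFIER` in the cURL sample, or check your own implementation against the example in RFC 7636, Appendix B. The function name is hypothetical.

```python
import base64
import hashlib


def code_challenge(code_verifier: str) -> str:
    """Hypothetical helper: derive the S256 code challenge from a verifier."""
    digest = hashlib.sha256(code_verifier.encode("ascii")).digest()
    return base64.urlsafe_b64encode(digest).rstrip(b"=").decode("ascii")


# Example verifier from RFC 7636, Appendix B. Never reuse it for a real approval.
print(code_challenge("dBjftJeZ4CVP-mB92K27uhbUJU1p1r_wW1gFWFOEjXk"))
# E9Melhoa2OwvFrEMTJguCHaoeK1t8URWbuGJSstw-cM
```

The pushed authorization request sends only the challenge. The verifier stays on your back end until the code exchange.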

The scope is `billing:attribution`. To also get a refresh token, ask for `billing:attribution offline_access`, which needs **Offline access** turned on for your app. Whether you need one depends on [how your back end bills](https://platform.claude.com/docs/en/manage-claude/oauth-apps/linked-billing/set-up-your-app#choose-whether-to-get-refresh-tokens). Adding `offline_access` for a customer who is already linked makes a new connection that replaces the earlier one: see [If a customer approves again](https://platform.claude.com/docs/en/manage-claude/oauth-apps/linked-billing/link-and-bill-a-customer#if-a-customer-approves-again).

On the approval page, the customer signs in to Claude if needed, selects the organization to link, and approves. Until your app is live, the person who approves must also set a spend cap for your app: see [Caps while testing](https://platform.claude.com/docs/en/manage-claude/oauth-apps/linked-billing/test-and-publish#caps-while-testing).

### Save the connection and its OAuth tokens

After the customer approves, `auth.claude.com` sends the browser to your redirect URI. Then do the following in your back end:

1. **Check the callback.** Check that its `state` matches the one you stored, which shows that the same browser came back. Check that its `iss` is `https://identity.anthropic.com/users`, which shows that the callback came from Claude. If either is missing or doesn’t match, stop.
2. **Check for an error.** If the callback carries an `error` parameter instead of a code, no connection was made. For the causes, see [Linked billing errors](https://platform.claude.com/docs/en/manage-claude/oauth-apps/linked-billing/errors#while-linking).
3. **Exchange the code at once.** Send it with the PKCE code verifier, the redirect URI from your pushed authorization request, and a client assertion. The code expires after 5 minutes.
4. **Store what the response returns.** The exchange returns the OAuth tokens only once.
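
The `state` check works only if the stored values are tied to the browser that started the flow. Here is a minimal sketch of one way to do that, assuming your app already has a session ID for each browser. The `pending_links` store and both function names are hypothetical, and a real back end would use its session store instead of a dictionary.

```python
from urllib.parse import parse_qs, urlsplit

# Hypothetical in-memory store, keyed by your app's own session ID.
pending_links: dict[str, dict[str, str]] = {}


def remember_link(session_id: str, state: str, code_verifier: str) -> None:
    """Save the values before you redirect the browser to the approval page."""
    pending_links[session_id] = {"state": state, "code_verifier": code_verifier}


def load_callback(session_id: str, callback_url: str) -> tuple[dict[str, str], str, str]:
    """Return the callback parameters, the stored state, and the stored verifier."""
    # pop() removes the entry, so each stored state is accepted for one callback only.
    pending = pending_links.pop(session_id, None)
    if pending is None:
        raise ValueError("no pending link for this session")

    # parse_qs() returns a list for each name; keep the first value.
    query = parse_qs(urlsplit(callback_url).query)
    params = {name: values[0] for name, values in query.items()}
    return params, pending["state"], pending["code_verifier"]
```

Keep the code and the verifier in memory until the exchange finishes, because you need both to retry after a timeout.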

These samples send the code exchange to `auth.claude.com` as a direct HTTPS request:

<CodeGroup exclude="shell:CLI">
  ```bash cURL
  curl https://auth.claude.com/v1/oauth/token \
    -H "content-type: application/json" \
    -d @- <<'JSON'
  {
    "grant_type": "authorization_code",
    "code": "AUTH_CODE",
    "code_verifier": "ORIGINAL_CODE_VERIFIER",
    "redirect_uri": "https://app.example.com/claude/billing/callback",
    "client_id": "clid_01ABcDeFgHiJkLmNoPqRsTuV",
    "client_assertion_type": "urn:ietf:params:oauth:client-assertion-type:jwt-bearer",
    "client_assertion": "YOUR_CLIENT_ASSERTION_JWT"
  }
  JSON
  ```

  <CodeGroupItem language="CLI">
    The `ant` CLI has no command for `auth.claude.com`. Send the request with cURL or in your application’s language.
  </CodeGroupItem>

  ```python Python
  import os
  import secrets
  from pathlib import Path

  import httpx2  # comes with the Anthropic SDK


  def handle_callback(params: dict[str, str], state: str, code_verifier: str) -> dict:
      if not secrets.compare_digest(params.get("state", "").encode(), state.encode()):
          raise ValueError("state does not match")
      if params.get("iss") != "https://identity.anthropic.com/users":
          raise ValueError("iss does not match")
      if "error" in params:
          raise PermissionError(params["error"])

      assertion_file = Path(os.environ["CLIENT_ASSERTION_FILE"])

      response = httpx2.post(
          "https://auth.claude.com/v1/oauth/token",
          json={
              "grant_type": "authorization_code",
              "code": params["code"],
              "code_verifier": code_verifier,
              "redirect_uri": "https://app.example.com/claude/billing/callback",
              "client_id": "clid_01ABcDeFgHiJkLmNoPqRsTuV",
              "client_assertion_type": "urn:ietf:params:oauth:client-assertion-type:jwt-bearer",
              "client_assertion": assertion_file.read_text().strip(),
          },
          timeout=10,
      )
      if not response.is_success:
          raise RuntimeError(f"Exchange failed: {response.status_code} {response.text}")
      return response.json()  # connection_id and the tokens
  ```

  ```typescript TypeScript
  import { timingSafeEqual } from "node:crypto";
  import { readFile } from "node:fs/promises";

  async function handleCallback(params: URLSearchParams, state: string, codeVerifier: string) {
    const received = new TextEncoder().encode(params.get("state") ?? "");
    const expected = new TextEncoder().encode(state);
    if (received.length !== expected.length || !timingSafeEqual(received, expected)) {
      throw new Error("state does not match");
    }
    if (params.get("iss") !== "https://identity.anthropic.com/users") {
      throw new Error("iss does not match");
    }
    if (params.has("error")) {
      throw new Error(`Linking failed: ${params.get("error")}`);
    }

    const jwt = await readFile(process.env.CLIENT_ASSERTION_FILE!, "utf8");

    const response = await fetch("https://auth.claude.com/v1/oauth/token", {
      method: "POST",
      redirect: "error",
      signal: AbortSignal.timeout(10_000),
      headers: { "content-type": "application/json" },
      body: JSON.stringify({
        grant_type: "authorization_code",
        code: params.get("code"),
        code_verifier: codeVerifier,
        redirect_uri: "https://app.example.com/claude/billing/callback",
        client_id: "clid_01ABcDeFgHiJkLmNoPqRsTuV",
        client_assertion_type: "urn:ietf:params:oauth:client-assertion-type:jwt-bearer",
        client_assertion: jwt.trim()
      })
    });
    if (!response.ok) {
      throw new Error(`Exchange failed: ${response.status} ${await response.text()}`);
    }
    return response.json(); // connection_id and the tokens
  }
  ```

  ```csharp C#
  using System.Net.Http.Json;
  using System.Security.Cryptography;
  using System.Text;
  using System.Text.Json;

  using var http = new HttpClient { Timeout = TimeSpan.FromSeconds(10) };

  async Task<JsonElement> HandleCallback(
      Dictionary<string, string> parameters,
      string state,
      string codeVerifier
  )
  {
      var received = Encoding.UTF8.GetBytes(parameters.GetValueOrDefault("state", ""));
      if (!CryptographicOperations.FixedTimeEquals(received, Encoding.UTF8.GetBytes(state)))
      {
          throw new InvalidOperationException("state does not match");
      }
      if (parameters.GetValueOrDefault("iss") != "https://identity.anthropic.com/users")
      {
          throw new InvalidOperationException("iss does not match");
      }
      if (parameters.TryGetValue("error", out var error))
      {
          throw new InvalidOperationException($"Linking failed: {error}");
      }

      var assertionFile = Environment.GetEnvironmentVariable("CLIENT_ASSERTION_FILE")!;
      var jwt = await File.ReadAllTextAsync(assertionFile);

      using var response = await http.PostAsJsonAsync(
          "https://auth.claude.com/v1/oauth/token",
          new Dictionary<string, string>
          {
              ["grant_type"] = "authorization_code",
              ["code"] = parameters["code"],
              ["code_verifier"] = codeVerifier,
              ["redirect_uri"] = "https://app.example.com/claude/billing/callback",
              ["client_id"] = "clid_01ABcDeFgHiJkLmNoPqRsTuV",
              ["client_assertion_type"] = "urn:ietf:params:oauth:client-assertion-type:jwt-bearer",
              ["client_assertion"] = jwt.Trim(),
          }
      );
      if (!response.IsSuccessStatusCode)
      {
          var details = await response.Content.ReadAsStringAsync();
          throw new HttpRequestException($"Exchange failed: {(int)response.StatusCode} {details}");
      }

      // connection_id and the tokens
      return await response.Content.ReadFromJsonAsync<JsonElement>();
  }
  ```

  ```go Go
  import (
  	"bytes"
  	"crypto/subtle"
  	"encoding/json"
  	"errors"
  	"fmt"
  	"io"
  	"net/http"
  	"net/url"
  	"os"
  	"strings"
  	"time"
  )

  var httpClient = &http.Client{Timeout: 10 * time.Second}

  func handleCallback(params url.Values, state, codeVerifier string) (map[string]any, error) {
  	if subtle.ConstantTimeCompare([]byte(params.Get("state")), []byte(state)) != 1 {
  		return nil, errors.New("state does not match")
  	}
  	if params.Get("iss") != "https://identity.anthropic.com/users" {
  		return nil, errors.New("iss does not match")
  	}
  	if params.Has("error") {
  		return nil, fmt.Errorf("linking failed: %s", params.Get("error"))
  	}

  	jwt, err := os.ReadFile(os.Getenv("CLIENT_ASSERTION_FILE"))
  	if err != nil {
  		return nil, err
  	}

  	body, err := json.Marshal(map[string]string{
  		"grant_type":            "authorization_code",
  		"code":                  params.Get("code"),
  		"code_verifier":         codeVerifier,
  		"redirect_uri":          "https://app.example.com/claude/billing/callback",
  		"client_id":             "clid_01ABcDeFgHiJkLmNoPqRsTuV",
  		"client_assertion_type": "urn:ietf:params:oauth:client-assertion-type:jwt-bearer",
  		"client_assertion":      strings.TrimSpace(string(jwt)),
  	})
  	if err != nil {
  		return nil, err
  	}

  	endpoint := "https://auth.claude.com/v1/oauth/token"
  	response, err := httpClient.Post(endpoint, "application/json", bytes.NewReader(body))
  	if err != nil {
  		return nil, err
  	}
  	defer response.Body.Close()
  	if response.StatusCode/100 != 2 {
  		details, _ := io.ReadAll(response.Body)
  		return nil, fmt.Errorf("exchange failed: %d %s", response.StatusCode, details)
  	}

  	var connection map[string]any // connection_id and the tokens
  	err = json.NewDecoder(response.Body).Decode(&connection)
  	return connection, err
  }
  ```

  ```java Java
  import module java.base;
  import module java.net.http;
  import com.fasterxml.jackson.databind.JsonNode;
  import com.fasterxml.jackson.databind.ObjectMapper; // Jackson comes with the Anthropic SDK

  final HttpClient http = HttpClient.newHttpClient();
  final ObjectMapper mapper = new ObjectMapper();

  JsonNode handleCallback(Map<String, String> params, String state, String codeVerifier)
          throws Exception {
      var received = params.getOrDefault("state", "").getBytes(StandardCharsets.UTF_8);
      if (!MessageDigest.isEqual(received, state.getBytes(StandardCharsets.UTF_8))) {
          throw new IllegalStateException("state does not match");
      }
      if (!"https://identity.anthropic.com/users".equals(params.get("iss"))) {
          throw new IllegalStateException("iss does not match");
      }
      if (params.containsKey("error")) {
          throw new IllegalStateException("Linking failed: " + params.get("error"));
      }

      var jwt = Files.readString(Path.of(System.getenv("CLIENT_ASSERTION_FILE")));

      var body = mapper.createObjectNode()
          .put("grant_type", "authorization_code")
          .put("code", params.get("code"))
          .put("code_verifier", codeVerifier)
          .put("redirect_uri", "https://app.example.com/claude/billing/callback")
          .put("client_id", "clid_01ABcDeFgHiJkLmNoPqRsTuV")
          .put("client_assertion_type", "urn:ietf:params:oauth:client-assertion-type:jwt-bearer")
          .put("client_assertion", jwt.strip());

      var request = HttpRequest.newBuilder(URI.create("https://auth.claude.com/v1/oauth/token"))
          .header("content-type", "application/json")
          .timeout(Duration.ofSeconds(10))
          .POST(HttpRequest.BodyPublishers.ofString(body.toString()))
          .build();
      var response = http.send(request, HttpResponse.BodyHandlers.ofString());
      if (response.statusCode() / 100 != 2) {
          throw new IOException("Exchange failed: " + response.statusCode() + " " + response.body());
      }
      return mapper.readTree(response.body()); // connection_id and the tokens
  }
  ```

  ```php PHP
  /** @param array<string, string> $params */
  function handleCallback(array $params, string $state, string $codeVerifier): mixed
  {
      if (!hash_equals($state, $params['state'] ?? '')) {
          throw new \RuntimeException('state does not match');
      }
      if (($params['iss'] ?? '') !== 'https://identity.anthropic.com/users') {
          throw new \RuntimeException('iss does not match');
      }
      if (isset($params['error'])) {
          throw new \RuntimeException("Linking failed: {$params['error']}");
      }

      $jwt = file_get_contents((string) getenv('CLIENT_ASSERTION_FILE'))
          ?: throw new \RuntimeException('Cannot read the client assertion file');

      $body = json_encode([
          'grant_type' => 'authorization_code',
          'code' => $params['code'],
          'code_verifier' => $codeVerifier,
          'redirect_uri' => 'https://app.example.com/claude/billing/callback',
          'client_id' => 'clid_01ABcDeFgHiJkLmNoPqRsTuV',
          'client_assertion_type' => 'urn:ietf:params:oauth:client-assertion-type:jwt-bearer',
          'client_assertion' => trim($jwt),
      ], JSON_THROW_ON_ERROR);

      $context = stream_context_create(['http' => [
          'method' => 'POST',
          'header' => 'content-type: application/json',
          'content' => $body,
          'timeout' => 10,
          'ignore_errors' => true, // keep the body of an error response
      ]]);
      $response = file_get_contents('https://auth.claude.com/v1/oauth/token', context: $context);
      $status = http_get_last_response_headers()[0] ?? '';
      if ($response === false || !preg_match('{^HTTP/\S+ 2}', $status)) {
          throw new \RuntimeException("Exchange failed: {$status} {$response}");
      }

      // connection_id and the tokens
      return json_decode($response, associative: true, flags: JSON_THROW_ON_ERROR);
  }
  ```

  ```ruby Ruby
  require "json"
  require "net/http"
  require "openssl"

  def handle_callback(params, state, code_verifier)
    raise "state does not match" unless OpenSSL.secure_compare(params["state"].to_s, state)
    raise "iss does not match" unless params["iss"] == "https://identity.anthropic.com/users"
    raise "Linking failed: #{params["error"]}" if params.key?("error")

    jwt = File.read(ENV.fetch("CLIENT_ASSERTION_FILE"))

    body = {
      grant_type: "authorization_code",
      code: params.fetch("code"),
      code_verifier:,
      redirect_uri: "https://app.example.com/claude/billing/callback",
      client_id: "clid_01ABcDeFgHiJkLmNoPqRsTuV",
      client_assertion_type: "urn:ietf:params:oauth:client-assertion-type:jwt-bearer",
      client_assertion: jwt.strip
    }
    response = Net::HTTP.start("auth.claude.com", 443, use_ssl: true, read_timeout: 10) do |http|
      http.post("/v1/oauth/token", body.to_json, "content-type" => "application/json")
    end
    unless response.is_a?(Net::HTTPSuccess)
      raise "Exchange failed: #{response.code} #{response.body}"
    end

    JSON.parse(response.body) # connection_id and the tokens
  end
  ```

  ```rust Rust
  // cargo add anyhow serde_json subtle
  // cargo add reqwest --features json
  // cargo add tokio --features fs
  use std::{collections::HashMap, env, time::Duration};

  use anyhow::{Context, Result, bail, ensure};
  use serde_json::{Value, json};
  use subtle::ConstantTimeEq;
  use tokio::fs;

  async fn handle_callback(
      params: &HashMap<String, String>,
      state: &str,
      code_verifier: &str,
  ) -> Result<Value> {
      let param = |name| params.get(name).with_context(|| format!("no {name}"));
      ensure!(
          bool::from(param("state")?.as_bytes().ct_eq(state.as_bytes())),
          "state does not match"
      );
      ensure!(
          param("iss")? == "https://identity.anthropic.com/users",
          "iss does not match"
      );
      if let Some(error) = params.get("error") {
          bail!("{error}");
      }

      let assertion = fs::read_to_string(env::var("CLIENT_ASSERTION_FILE")?).await?;

      let request = json!({
          "grant_type": "authorization_code",
          "code": param("code")?,
          "code_verifier": code_verifier,
          "redirect_uri": "https://app.example.com/claude/billing/callback",
          "client_id": "clid_01ABcDeFgHiJkLmNoPqRsTuV",
          "client_assertion_type": "urn:ietf:params:oauth:client-assertion-type:jwt-bearer",
          "client_assertion": assertion.trim(),
      });
      let http = reqwest::Client::builder()
          .redirect(reqwest::redirect::Policy::none())
          .build()?;
      let response = http
          .post("https://auth.claude.com/v1/oauth/token")
          .json(&request)
          .timeout(Duration::from_secs(10))
          .send()
          .await?;
      let status = response.status();
      ensure!(
          status.is_success(),
          "Exchange failed: {status} {}",
          response.text().await?
      );
      Ok(response.json().await?) // connection_id and the tokens
  }
  ```
</CodeGroup>

The response holds these values:

| Value | What it is | What to do with it |
| ----- | ----- | ----- |
| `connection_id` | The connection’s ID | Store it with the customer’s record, to end the connection from your back end later |
| `access_token` | The customer’s own token, separate from your service account’s: it can bill only this customer, for up to 1 hour | Store it as a secret |
| `refresh_token` | A token that gets new access tokens, if you asked for `offline_access` | Store it as a secret |

The response doesn’t say which organization the customer linked.

The requests on this page are sent as your service account, so they don’t need the OAuth tokens. Store the tokens anyway: you need them to [use a separate credential for each customer](https://platform.claude.com/docs/en/manage-claude/oauth-apps/linked-billing/credential-for-each-customer). If you asked for a refresh token, you can’t get it again unless you unlink the customer and they link again.

If the exchange fails, your next step depends on how it failed:

* **The exchange returns `unauthorized_client`:** Usually, your app has no operator service account or default workspace, or the workspace is archived. See [how to fix `unauthorized_client`](https://platform.claude.com/docs/en/manage-claude/oauth-apps/linked-billing/errors#code-exchange-unauthorized-client).
* **The exchange returns `invalid_grant`:** The redirect URI or the verifier was wrong, or the code expired or was already used. A wrong redirect URI or verifier uses up the code, so the customer has to approve again. For a customer who is already linked, see [If a customer approves again](https://platform.claude.com/docs/en/manage-claude/oauth-apps/linked-billing/link-and-bill-a-customer#if-a-customer-approves-again).
* **The exchange timed out:** [Send the same code once more](https://platform.claude.com/docs/en/manage-claude/oauth-apps/linked-billing/link-and-bill-a-customer#if-the-code-exchange-times-out).
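
These three cases could be handled as in the following sketch. The token endpoint’s error response names its code in an `error` field. The sketch assumes that your HTTP client signals a timeout with `TimeoutError`. Swap in your client’s own timeout exception. The function names and returned labels are hypothetical.

```python
from typing import Callable


def exchange_with_one_retry(send: Callable[[], dict]) -> dict:
    """Call send(), and call it once more if the first attempt times out."""
    try:
        return send()
    except TimeoutError:  # assumption: replace with your HTTP client's timeout exception
        # send() must use the same code. A second timeout propagates to the caller.
        return send()


def next_step(error_body: dict, already_linked: bool) -> str:
    """Map a failed exchange to a hypothetical action label."""
    error = error_body.get("error")
    if error == "unauthorized_client":
        return "fix_app_setup"  # usually the service account or default workspace
    if error == "invalid_grant":
        if already_linked:
            return "handle_repeat_approval"  # see "If a customer approves again"
        return "ask_customer_to_approve_again"
    return "log_and_investigate"
```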

## Bill a request

Send every request for this customer as your operator service account, and put the customer’s user profile ID in the `anthropic-user-profile-id` header. The SDK sends that header for you from its user profile parameter. The header makes the request count toward that profile’s usage, no matter who pays. Then choose, for each request, whether you or the customer pays. An organization that Anthropic has [limited to billing customers](https://platform.claude.com/docs/en/manage-claude/oauth-apps/linked-billing#limited-to-billing-customers) must bill the customer.

### Your customer pays

To bill a request to the customer, set the `anthropic-user-profile-id` header to the profile that holds their connection, and also send:

* [`billing_policy`](https://platform.claude.com/docs/en/api/beta/messages/create) in the request body, set to `{"type": "billing_policy", "bill_to": "user_profile"}`
* the `user-profiles-billing-2026-10-01` beta header

<Warning>
  If a request names another linked customer’s profile, Anthropic bills that customer’s organization, and no error tells you.
</Warning>

Before you send a request, check that its profile ID belongs to the customer you mean to bill. Your test customer pays real money for these requests, as any customer would.

<CodeGroup>
  ```bash cURL
  curl https://api.anthropic.com/v1/messages \
    -H "authorization: Bearer $ANTHROPIC_AUTH_TOKEN" \
    -H "anthropic-version: 2026-10-21" \
    -H "anthropic-beta: user-profiles-billing-2026-10-01" \
    -H "anthropic-user-profile-id: uprof_01HV9Z" \
    -H "content-type: application/json" \
    -d '{
      "model": "claude-opus-5-6",
      "max_tokens": 1024,
      "messages": [{"role": "user", "content": "Hello, Claude"}],
      "billing_policy": {"type": "billing_policy", "bill_to": "user_profile"}
    }'
  ```

  ```bash CLI
  ant beta:messages create \
    --beta user-profiles-billing-2026-10-01 \
    --user-profile-id uprof_01HV9Z \
    --model claude-opus-5-6 \
    --max-tokens 1024 \
    --message '{role: user, content: "Hello, Claude"}' \
    --billing-policy '{type: billing_policy, bill_to: user_profile}'
  ```

  ```python Python
  import anthropic

  client = anthropic.Anthropic()

  message = client.beta.messages.create(
      model="claude-opus-5-6",
      max_tokens=1024,
      messages=[{"role": "user", "content": "Hello, Claude"}],
      betas=["user-profiles-billing-2026-10-01"],
      user_profile_id="uprof_01HV9Z",
      billing_policy={"type": "billing_policy", "bill_to": "user_profile"},
  )

  for block in message.content:
      if block.type == "text":
          print(block.text)
  ```

  ```typescript TypeScript
  import Anthropic from "@anthropic-ai/sdk";

  const client = new Anthropic();

  const message = await client.beta.messages.create({
    model: "claude-opus-5-6",
    max_tokens: 1024,
    messages: [{ role: "user", content: "Hello, Claude" }],
    betas: ["user-profiles-billing-2026-10-01"],
    user_profile_id: "uprof_01HV9Z",
    billing_policy: { type: "billing_policy", bill_to: "user_profile" }
  });

  for (const block of message.content) {
    if (block.type === "text") {
      console.log(block.text);
    }
  }
  ```

  ```csharp C#
  using Anthropic;
  using Anthropic.Models.Beta.Messages;
  using Model = Anthropic.Models.Messages.Model;

  AnthropicClient client = new();

  var message = await client.Beta.Messages.Create(
      new MessageCreateParams
      {
          Model = Model.ClaudeOpus5_6,
          MaxTokens = 1024,
          Messages = [new BetaUserMessageParam { Content = "Hello, Claude" }],
          Betas = ["user-profiles-billing-2026-10-01"],
          UserProfileID = "uprof_01HV9Z",
          BillingPolicy = new() { BillTo = BetaBillTo.UserProfile },
      }
  );

  foreach (var block in message.Content)
  {
      if (block.TryPickText(out var textBlock))
      {
          Console.WriteLine(textBlock.Text);
      }
  }
  ```

  ```go Go
  package main

  import (
  	"context"
  	"fmt"
  	"log"

  	"github.com/anthropics/anthropic-sdk-go/v2"
  )

  func main() {
  	client := anthropic.NewClient()

  	message, err := client.Beta.Messages.New(context.Background(), anthropic.BetaMessageNewParams{
  		Model:     anthropic.ModelClaudeOpus5_6,
  		MaxTokens: 1024,
  		Messages: []anthropic.BetaMessageParam{
  			anthropic.NewBetaUserMessage(anthropic.NewBetaTextBlock("Hello, Claude")),
  		},
  		Betas:         []anthropic.AnthropicBeta{"user-profiles-billing-2026-10-01"},
  		UserProfileID: anthropic.String("uprof_01HV9Z"),
  		BillingPolicy: anthropic.BetaBillingPolicyParam{BillTo: anthropic.BetaBillToUserProfile},
  	})
  	if err != nil {
  		log.Fatal(err)
  	}

  	for _, block := range message.Content {
  		if textBlock, ok := block.AsAny().(anthropic.BetaTextBlock); ok {
  			fmt.Println(textBlock.Text)
  		}
  	}
  }
  ```

  ```java Java
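  import com.anthropic.client.AnthropicClient;
  import com.anthropic.client.okhttp.AnthropicOkHttpClient;
  import com.anthropic.models.beta.messages.BetaBillTo;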
  import com.anthropic.models.beta.messages.BetaBillingPolicy;
  import com.anthropic.models.beta.messages.MessageCreateParams;
  import com.anthropic.models.messages.Model;

  void main() {
      AnthropicClient client = AnthropicOkHttpClient.fromEnv();

      var params = MessageCreateParams.builder()
          .model(Model.CLAUDE_OPUS_5_6)
          .maxTokens(1024)
          .addUserMessage("Hello, Claude")
          .addBeta("user-profiles-billing-2026-10-01")
          .userProfileId("uprof_01HV9Z")
          .billingPolicy(BetaBillingPolicy.builder()
              .billTo(BetaBillTo.USER_PROFILE)
              .build())
          .build();
      var message = client.beta().messages().create(params);

      for (var block : message.content()) {
          block.text().ifPresent(textBlock -> IO.println(textBlock.text()));
      }
  }
  ```

  ```php PHP
  use Anthropic\Client;
  use Anthropic\Beta\Messages\BetaBillingPolicy;
  use Anthropic\Beta\Messages\BetaBillTo;
  use Anthropic\Beta\Messages\BetaTextBlock;
  use Anthropic\Messages\Model;

  $client = new Client();

  $message = $client->beta->messages->create(
      maxTokens: 1024,
      messages: [['role' => 'user', 'content' => 'Hello, Claude']],
      model: Model::CLAUDE_OPUS_5_6,
      betas: ['user-profiles-billing-2026-10-01'],
      userProfileID: 'uprof_01HV9Z',
      billingPolicy: BetaBillingPolicy::with(billTo: BetaBillTo::USER_PROFILE),
  );

  foreach ($message->content as $block) {
      if ($block instanceof BetaTextBlock) {
          echo $block->text, PHP_EOL;
      }
  }
  ```

  ```ruby Ruby
  require "anthropic"

  client = Anthropic::Client.new

  message = client.beta.messages.create(
    model: Anthropic::Model::CLAUDE_OPUS_5_6,
    max_tokens: 1024,
    messages: [{ role: "user", content: "Hello, Claude" }],
    betas: ["user-profiles-billing-2026-10-01"],
    user_profile_id: "uprof_01HV9Z",
    billing_policy: { type: :billing_policy, bill_to: :user_profile }
  )

  message.content.each do |block|
    puts(block.text) if block.is_a?(Anthropic::Beta::BetaTextBlock)
  end
  ```

  ```rust Rust
  use anthropic::{
      Client,
      types::{
          beta::{
              AnthropicBeta,
              messages::{BetaBillTo, BetaBillingPolicy, BetaMessageParam, MessageCreateParams},
          },
          messages::Model,
      },
  };

  #[tokio::main]
  async fn main() -> anthropic::Result<()> {
      let client = Client::from_env()?;

      let question = BetaMessageParam::user("Hello, Claude");
      let params = MessageCreateParams::builder()
          .model(Model::ClaudeOpus5_6)
          .max_tokens(1024)
          .messages([question])
          .add_beta(AnthropicBeta::UserProfilesBilling2026_10_01)
          .user_profile_id("uprof_01HV9Z")
          .billing_policy(BetaBillingPolicy::new().bill_to(BetaBillTo::UserProfile))
          .build();
      let message = client.beta().messages().create(params).await?;
      println!("{}", message.text());
      Ok(())
  }
  ```
</CodeGroup>
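
The samples hard-code the profile ID. Because a wrong ID bills another customer without an error, one safeguard is to look the ID up from your own records for the signed-in customer, and never accept it from the browser. This is a minimal sketch: `customer_billing_params` and the `linked_profiles` mapping are hypothetical, and the returned keys match the Python sample’s arguments.

```python
from collections.abc import Mapping


def customer_billing_params(customer_id: str, linked_profiles: Mapping[str, str]) -> dict:
    """Build the billing arguments for one customer.

    linked_profiles is a hypothetical map from your customer IDs to the user
    profile that holds each customer's connection.
    """
    profile_id = linked_profiles.get(customer_id)
    if profile_id is None:
        # Stop here rather than fall back to some other profile.
        raise LookupError(f"customer {customer_id} has no linked profile")

    return {
        "betas": ["user-profiles-billing-2026-10-01"],
        "user_profile_id": profile_id,
        "billing_policy": {"type": "billing_policy", "bill_to": "user_profile"},
    }
```

You could then pass the result with `**` to `client.beta.messages.create`, next to `model`, `max_tokens`, and `messages`.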

The Claude API either bills the customer or refuses the request. It never bills you instead. On `/v1/messages`, the response to a refused request carries its code in `error.details.error_code`. A refusal can have these causes:

* **A new connection:** A new connection can take about 10 seconds to work after the code exchange. If your first request is refused with `user_profile_billing_not_authorized` within those 10 seconds, send it again after they pass. If it’s still refused, see [how to fix `user_profile_billing_not_authorized`](https://platform.claude.com/docs/en/manage-claude/oauth-apps/linked-billing/errors#user-profile-billing-not-authorized).
* **A customer who can’t be billed:** `user_profile_not_billable` can mean that the customer’s organization can’t be billed, for example because it has no billing set up. See [how to fix `user_profile_not_billable`](https://platform.claude.com/docs/en/manage-claude/oauth-apps/linked-billing/errors#user-profile-not-billable).
* **A spend limit or no credit:** Requests are refused with `linked_organization_spend_limit_reached` when the customer’s spend through your app reaches their cap or their organization reaches its own monthly spend limit. The same happens when no credit on their account can pay.
* **Anything else:** See [Linked billing errors while billing](https://platform.claude.com/docs/en/manage-claude/oauth-apps/linked-billing/errors#while-billing).
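
For a `402` or `403`, sending the same request again doesn’t help while the cause lasts, and a new connection’s first seconds are an exception. Here is a minimal sketch that reads the code and decides whether to wait, assuming you have the parsed JSON error body and recorded when the code exchange finished. The function names are hypothetical.

```python
from typing import Optional

# A new connection can take about this long to work after the code exchange.
NEW_CONNECTION_SECONDS = 10.0


def refusal_code(body: dict) -> Optional[str]:
    """Read error.details.error_code, or return None if it's missing."""
    details = (body.get("error") or {}).get("details") or {}
    return details.get("error_code")


def retry_delay(body: dict, seconds_since_exchange: float) -> Optional[float]:
    """Return how long to wait before one retry, or None if a new connection isn't the cause."""
    is_new = seconds_since_exchange < NEW_CONNECTION_SECONDS
    if refusal_code(body) == "user_profile_billing_not_authorized" and is_new:
        # Wait out the rest of the window, then send the request again.
        return NEW_CONNECTION_SECONDS - seconds_since_exchange
    return None
```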

### You pay

To pay for a request yourself, keep sending the customer’s user profile ID in the header. Then, either leave `billing_policy` out or set its `bill_to` to `"self"`.

If Anthropic has [limited your organization to billing customers](https://platform.claude.com/docs/en/manage-claude/oauth-apps/linked-billing#limited-to-billing-customers), the Claude API refuses these requests with [`linked_billing_required`](https://platform.claude.com/docs/en/manage-claude/oauth-apps/linked-billing/errors#linked-billing-required).
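
If your back end picks the payer for each request, it can build the billing parts in one place. This minimal sketch returns the extra headers and body fields for a direct HTTP request, and it leaves `billing_policy` out when you pay. `billing_fields` and the `limited_to_customers` flag are hypothetical, and you would set the flag from your own configuration.

```python
def billing_fields(
    profile_id: str, customer_pays: bool, limited_to_customers: bool = False
) -> tuple[dict[str, str], dict]:
    """Return (extra headers, extra body fields) for a /v1/messages request."""
    # The profile header goes on every request, no matter who pays.
    headers = {"anthropic-user-profile-id": profile_id}

    if customer_pays:
        headers["anthropic-beta"] = "user-profiles-billing-2026-10-01"
        policy = {"type": "billing_policy", "bill_to": "user_profile"}
        return headers, {"billing_policy": policy}

    if limited_to_customers:  # hypothetical flag from your own configuration
        # The Claude API would refuse this request with linked_billing_required.
        raise ValueError("this organization must bill the customer")

    # You pay: no billing_policy, so the beta header isn't needed.
    return headers, {}
```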

Without `billing_policy`, the beta header is optional:

<CodeGroup>
  ```bash cURL
  curl https://api.anthropic.com/v1/messages \
    -H "authorization: Bearer $ANTHROPIC_AUTH_TOKEN" \
    -H "anthropic-version: 2026-10-21" \
    -H "anthropic-user-profile-id: uprof_01HV9Z" \
    -H "content-type: application/json" \
    -d '{
      "model": "claude-opus-5-6",
      "max_tokens": 1024,
      "messages": [{"role": "user", "content": "Hello, Claude"}]
    }'
  ```

  ```bash CLI
  ant messages create \
    --user-profile-id uprof_01HV9Z \
    --model claude-opus-5-6 \
    --max-tokens 1024 \
    --message '{role: user, content: "Hello, Claude"}'
  ```

  ```python Python
  import anthropic

  client = anthropic.Anthropic()

  message = client.messages.create(
      model="claude-opus-5-6",
      max_tokens=1024,
      messages=[{"role": "user", "content": "Hello, Claude"}],
      user_profile_id="uprof_01HV9Z",
  )

  for block in message.content:
      if block.type == "text":
          print(block.text)
  ```

  ```typescript TypeScript
  import Anthropic from "@anthropic-ai/sdk";

  const client = new Anthropic();

  const message = await client.messages.create({
    model: "claude-opus-5-6",
    max_tokens: 1024,
    messages: [{ role: "user", content: "Hello, Claude" }],
    user_profile_id: "uprof_01HV9Z"
  });

  for (const block of message.content) {
    if (block.type === "text") {
      console.log(block.text);
    }
  }
  ```

  ```csharp C#
  using Anthropic;
  using Anthropic.Models.Messages;

  AnthropicClient client = new();

  var message = await client.Messages.Create(
      new MessageCreateParams
      {
          Model = Model.ClaudeOpus5_6,
          MaxTokens = 1024,
          Messages = [new UserMessageParam { Content = "Hello, Claude" }],
          UserProfileID = "uprof_01HV9Z",
      }
  );

  foreach (var block in message.Content)
  {
      if (block.TryPickText(out var textBlock))
      {
          Console.WriteLine(textBlock.Text);
      }
  }
  ```

  ```go Go
  package main

  import (
  	"context"
  	"fmt"
  	"log"

  	"github.com/anthropics/anthropic-sdk-go/v2"
  )

  func main() {
  	client := anthropic.NewClient()

  	message, err := client.Messages.New(context.Background(), anthropic.MessageNewParams{
  		Model:     anthropic.ModelClaudeOpus5_6,
  		MaxTokens: 1024,
  		Messages: []anthropic.MessageParam{
  			anthropic.NewUserMessage(anthropic.NewTextBlock("Hello, Claude")),
  		},
  		UserProfileID: anthropic.String("uprof_01HV9Z"),
  	})
  	if err != nil {
  		log.Fatal(err)
  	}

  	for _, block := range message.Content {
  		if textBlock, ok := block.AsAny().(anthropic.TextBlock); ok {
  			fmt.Println(textBlock.Text)
  		}
  	}
  }
  ```

  ```java Java
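  import com.anthropic.client.AnthropicClient;
  import com.anthropic.client.okhttp.AnthropicOkHttpClient;
  import com.anthropic.models.messages.MessageCreateParams;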
  import com.anthropic.models.messages.Model;

  void main() {
      AnthropicClient client = AnthropicOkHttpClient.fromEnv();

      var params = MessageCreateParams.builder()
          .model(Model.CLAUDE_OPUS_5_6)
          .maxTokens(1024)
          .addUserMessage("Hello, Claude")
          .userProfileId("uprof_01HV9Z")
          .build();
      var message = client.messages().create(params);

      for (var block : message.content()) {
          block.text().ifPresent(textBlock -> IO.println(textBlock.text()));
      }
  }
  ```

  ```php PHP
  use Anthropic\Client;
  use Anthropic\Messages\Model;
  use Anthropic\Messages\TextBlock;

  $client = new Client();

  $message = $client->messages->create(
      maxTokens: 1024,
      messages: [['role' => 'user', 'content' => 'Hello, Claude']],
      model: Model::CLAUDE_OPUS_5_6,
      userProfileID: 'uprof_01HV9Z',
  );

  foreach ($message->content as $block) {
      if ($block instanceof TextBlock) {
          echo $block->text, PHP_EOL;
      }
  }
  ```

  ```ruby Ruby
  require "anthropic"

  client = Anthropic::Client.new

  message = client.messages.create(
    model: Anthropic::Model::CLAUDE_OPUS_5_6,
    max_tokens: 1024,
    messages: [{ role: "user", content: "Hello, Claude" }],
    user_profile_id: "uprof_01HV9Z"
  )

  message.content.each do |block|
    puts(block.text) if block.is_a?(Anthropic::Models::TextBlock)
  end
  ```

  ```rust Rust
  use anthropic::{
      Client,
      types::messages::{MessageCreateParams, MessageParam, Model},
  };

  #[tokio::main]
  async fn main() -> anthropic::Result<()> {
      let client = Client::from_env()?;

      let question = MessageParam::user("Hello, Claude");
      let params = MessageCreateParams::builder()
          .model(Model::ClaudeOpus5_6)
          .max_tokens(1024)
          .messages([question])
          .user_profile_id("uprof_01HV9Z")
          .build();
      let message = client.messages().create(params).await?;
      println!("{}", message.text());
      Ok(())
  }
  ```
</CodeGroup>

With `bill_to` set to `"self"`, the request needs the beta header:

<CodeGroup>
  ```bash cURL
  curl https://api.anthropic.com/v1/messages \
    -H "authorization: Bearer $ANTHROPIC_AUTH_TOKEN" \
    -H "anthropic-version: 2026-10-21" \
    -H "anthropic-beta: user-profiles-billing-2026-10-01" \
    -H "anthropic-user-profile-id: uprof_01HV9Z" \
    -H "content-type: application/json" \
    -d '{
      "model": "claude-opus-5-6",
      "max_tokens": 1024,
      "messages": [{"role": "user", "content": "Hello, Claude"}],
      "billing_policy": {"type": "billing_policy", "bill_to": "self"}
    }'
  ```

  ```bash CLI
  ant beta:messages create \
    --beta user-profiles-billing-2026-10-01 \
    --user-profile-id uprof_01HV9Z \
    --model claude-opus-5-6 \
    --max-tokens 1024 \
    --message '{role: user, content: "Hello, Claude"}' \
    --billing-policy '{type: billing_policy, bill_to: self}'
  ```

  ```python Python
  import anthropic

  client = anthropic.Anthropic()

  message = client.beta.messages.create(
      model="claude-opus-5-6",
      max_tokens=1024,
      messages=[{"role": "user", "content": "Hello, Claude"}],
      betas=["user-profiles-billing-2026-10-01"],
      user_profile_id="uprof_01HV9Z",
      billing_policy={"type": "billing_policy", "bill_to": "self"},
  )

  for block in message.content:
      if block.type == "text":
          print(block.text)
  ```

  ```typescript TypeScript
  import Anthropic from "@anthropic-ai/sdk";

  const client = new Anthropic();

  const message = await client.beta.messages.create({
    model: "claude-opus-5-6",
    max_tokens: 1024,
    messages: [{ role: "user", content: "Hello, Claude" }],
    betas: ["user-profiles-billing-2026-10-01"],
    user_profile_id: "uprof_01HV9Z",
    billing_policy: { type: "billing_policy", bill_to: "self" }
  });

  for (const block of message.content) {
    if (block.type === "text") {
      console.log(block.text);
    }
  }
  ```

  ```csharp C#
  using Anthropic;
  using Anthropic.Models.Beta.Messages;
  using Model = Anthropic.Models.Messages.Model;

  AnthropicClient client = new();

  var message = await client.Beta.Messages.Create(
      new MessageCreateParams
      {
          Model = Model.ClaudeOpus5_6,
          MaxTokens = 1024,
          Messages = [new BetaUserMessageParam { Content = "Hello, Claude" }],
          Betas = ["user-profiles-billing-2026-10-01"],
          UserProfileID = "uprof_01HV9Z",
          BillingPolicy = new() { BillTo = BetaBillTo.Self },
      }
  );

  foreach (var block in message.Content)
  {
      if (block.TryPickText(out var textBlock))
      {
          Console.WriteLine(textBlock.Text);
      }
  }
  ```

  ```go Go
  package main

  import (
  	"context"
  	"fmt"
  	"log"

  	"github.com/anthropics/anthropic-sdk-go/v2"
  )

  func main() {
  	client := anthropic.NewClient()

  	message, err := client.Beta.Messages.New(context.Background(), anthropic.BetaMessageNewParams{
  		Model:     anthropic.ModelClaudeOpus5_6,
  		MaxTokens: 1024,
  		Messages: []anthropic.BetaMessageParam{
  			anthropic.NewBetaUserMessage(anthropic.NewBetaTextBlock("Hello, Claude")),
  		},
  		Betas:         []anthropic.AnthropicBeta{"user-profiles-billing-2026-10-01"},
  		UserProfileID: anthropic.String("uprof_01HV9Z"),
  		BillingPolicy: anthropic.BetaBillingPolicyParam{BillTo: anthropic.BetaBillToSelf},
  	})
  	if err != nil {
  		log.Fatal(err)
  	}

  	for _, block := range message.Content {
  		if textBlock, ok := block.AsAny().(anthropic.BetaTextBlock); ok {
  			fmt.Println(textBlock.Text)
  		}
  	}
  }
  ```

  ```java Java
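  import com.anthropic.client.AnthropicClient;
  import com.anthropic.client.okhttp.AnthropicOkHttpClient;
  import com.anthropic.models.beta.messages.BetaBillTo;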
  import com.anthropic.models.beta.messages.BetaBillingPolicy;
  import com.anthropic.models.beta.messages.MessageCreateParams;
  import com.anthropic.models.messages.Model;

  void main() {
      AnthropicClient client = AnthropicOkHttpClient.fromEnv();

      var params = MessageCreateParams.builder()
          .model(Model.CLAUDE_OPUS_5_6)
          .maxTokens(1024)
          .addUserMessage("Hello, Claude")
          .addBeta("user-profiles-billing-2026-10-01")
          .userProfileId("uprof_01HV9Z")
          .billingPolicy(BetaBillingPolicy.builder()
              .billTo(BetaBillTo.SELF)
              .build())
          .build();
      var message = client.beta().messages().create(params);

      for (var block : message.content()) {
          block.text().ifPresent(textBlock -> IO.println(textBlock.text()));
      }
  }
  ```

  ```php PHP
  use Anthropic\Client;
  use Anthropic\Beta\Messages\BetaBillingPolicy;
  use Anthropic\Beta\Messages\BetaBillTo;
  use Anthropic\Beta\Messages\BetaTextBlock;
  use Anthropic\Messages\Model;

  $client = new Client();

  $message = $client->beta->messages->create(
      maxTokens: 1024,
      messages: [['role' => 'user', 'content' => 'Hello, Claude']],
      model: Model::CLAUDE_OPUS_5_6,
      betas: ['user-profiles-billing-2026-10-01'],
      userProfileID: 'uprof_01HV9Z',
      billingPolicy: BetaBillingPolicy::with(billTo: BetaBillTo::SELF),
  );

  foreach ($message->content as $block) {
      if ($block instanceof BetaTextBlock) {
          echo $block->text, PHP_EOL;
      }
  }
  ```

  ```ruby Ruby
  require "anthropic"

  client = Anthropic::Client.new

  message = client.beta.messages.create(
    model: Anthropic::Model::CLAUDE_OPUS_5_6,
    max_tokens: 1024,
    messages: [{ role: "user", content: "Hello, Claude" }],
    betas: ["user-profiles-billing-2026-10-01"],
    user_profile_id: "uprof_01HV9Z",
    billing_policy: { type: :billing_policy, bill_to: :self }
  )

  message.content.each do |block|
    puts(block.text) if block.is_a?(Anthropic::Beta::BetaTextBlock)
  end
  ```

  ```rust Rust
  use anthropic::{
      Client,
      types::{
          beta::{
              AnthropicBeta,
              messages::{BetaBillTo, BetaBillingPolicy, BetaMessageParam, MessageCreateParams},
          },
          messages::Model,
      },
  };

  #[tokio::main]
  async fn main() -> anthropic::Result<()> {
      let client = Client::from_env()?;

      let question = BetaMessageParam::user("Hello, Claude");
      let params = MessageCreateParams::builder()
          .model(Model::ClaudeOpus5_6)
          .max_tokens(1024)
          .messages([question])
          .add_beta(AnthropicBeta::UserProfilesBilling2026_10_01)
          .user_profile_id("uprof_01HV9Z")
          .billing_policy(BetaBillingPolicy::new().bill_to(BetaBillTo::Self_))
          .build();
      let message = client.beta().messages().create(params).await?;
      println!("{}", message.text());
      Ok(())
  }
  ```
</CodeGroup>

## Check the result

First, check in the Claude Console that the customer is linked:

* Your User profiles page displays the customer’s profile as **Linked**. Only members with the Admin role see this status.
* Your app’s **Overview** tab lists the customer under **Linked customers**, with the connection ID that you stored.

Then, check the bill in the Console. A billed request that succeeds returns a normal response, which doesn’t say who paid. Members of the test customer’s organization with the Admin or Billing role can open its [Linked platforms](https://platform.claude.com/keys/linked-platforms) page.

| Where | What it displays | How soon |
| ----- | ----- | ----- |
| The test customer’s [Linked platforms](https://platform.claude.com/keys/linked-platforms) page | Your app’s spend this month, against the cap | Within about a minute |
| The test customer’s Linked platforms page | Your app’s cost and usage this month | Every few hours |
| Your [User profiles](https://platform.claude.com/customers/user-profiles) page | **Requests** and **Tokens** count the request. **Your spend** doesn’t. | About once an hour, though a request can take a few hours to appear |

When the test works, [publish your app](https://platform.claude.com/docs/en/manage-claude/oauth-apps/linked-billing/test-and-publish#publish-the-app) so that your customers can link it.

## What to tell your customers

Before real customers link, tell them these things in your product:

* **Who can approve:** A person with the Admin or Billing role in their Claude organization.
* **Which account in your product they’re linking:** Show it beside the button that sends them to approve.
* **Which Claude account they’re using:** Ask them to check the account that the approval page displays.
* **That they’re linked:** After the code exchange, say that the customer is linked, not that billing is active. A customer’s organization can link before Anthropic can bill it, for example before it has billing set up.
* **What you bill them for:** Only the Claude usage that they and their users cause in your product. For the full rule, see [What you may bill](https://platform.claude.com/docs/en/manage-claude/oauth-apps/linked-billing#what-you-may-bill).

## Rules and special cases

These sections give the rules behind the earlier steps and what to do in particular cases.

### If your federation rule and client authentication expect different audiences

Your back end sends a JWT from your identity provider in two places:

* **To federation, for the Claude API:** The JWT must have your federation rule’s audience. A rule that leaves its audience blank expects `https://api.anthropic.com`.
* **To `auth.claude.com`, as the client assertion:** The JWT must have exactly one audience, your app’s **Expected audience**, from its **Client authentication** tab.

If your rule leaves its audience blank, the two audiences usually differ, so get a separate JWT for each one from your identity provider. The SDK and CLI read the federation JWT from the file that `ANTHROPIC_IDENTITY_TOKEN_FILE` names. The client assertion goes in the file that `CLIENT_ASSERTION_FILE` names.
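
To catch a swapped or mismatched token early, you can read each JWT’s `aud` claim before you send it. The following is a minimal sketch for debugging, and it doesn’t verify signatures. The function names, the demo tokens, and the `https://app.example.com` audience are hypothetical.

```python
import base64
import json
from typing import Optional

# The audience that a federation rule with a blank audience expects.
DEFAULT_FEDERATION_AUDIENCE = "https://api.anthropic.com"


def read_audiences(jwt: str) -> list[str]:
    """Return the aud claim as a list, without verifying the signature."""
    payload = jwt.strip().split(".")[1]
    payload += "=" * (-len(payload) % 4)  # Restore the padding that JWTs drop.
    aud = json.loads(base64.urlsafe_b64decode(payload)).get("aud", [])
    return [aud] if isinstance(aud, str) else list(aud)


def fits_federation(jwt: str, rule_audience: Optional[str] = None) -> bool:
    # The JWT must have the federation rule's audience.
    return (rule_audience or DEFAULT_FEDERATION_AUDIENCE) in read_audiences(jwt)


def fits_client_assertion(jwt: str, expected_audience: str) -> bool:
    # The client assertion must have exactly one audience.
    return read_audiences(jwt) == [expected_audience]


def demo_jwt(aud) -> str:
    """Build a hypothetical unsigned token, for this example only."""

    def encode(obj: dict) -> str:
        raw = json.dumps(obj).encode()
        return base64.urlsafe_b64encode(raw).rstrip(b"=").decode()

    return ".".join([encode({"alg": "none"}), encode({"aud": aud}), ""])


expected = "https://app.example.com"  # Hypothetical Expected audience.
federation_jwt = demo_jwt(DEFAULT_FEDERATION_AUDIENCE)
print(fits_federation(federation_jwt))  # True
print(fits_client_assertion(federation_jwt, expected))  # False
```

To check real tokens, pass in the contents of the two files in place of the demo token.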

### If the code exchange times out

An authorization code works only once, but a retry after a timeout is safe. If the first try never reached `auth.claude.com`, a retry within the code’s 5-minute lifetime succeeds. If the first try got through, the retry returns `invalid_grant` and changes nothing. In that case, [check whether the customer is linked](https://platform.claude.com/docs/en/manage-claude/oauth-apps/linked-billing/manage-customers#check-a-links-status):

* **Not linked:** Start again from the pushed authorization request.
* **Linked:** You don’t have the connection ID or OAuth tokens that the lost response held. If you asked for `billing:attribution` alone, send the customer to approve again with the same scope. That returns the same connection ID and a new access token. If you also asked for `offline_access`, follow [Link a customer again](https://platform.claude.com/docs/en/manage-claude/oauth-apps/linked-billing/manage-customers#link-a-customer-again).
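
These cases can be sketched as one retry function. In this sketch, `exchange` and `is_linked` are hypothetical stand-ins for your own code exchange and link status check, and it assumes that your `exchange` raises a hypothetical `InvalidGrant` exception when the response is `invalid_grant`. The action names are also hypothetical.

```python
from typing import Callable, Optional


class InvalidGrant(Exception):
    """Hypothetical: your exchange raises this on an invalid_grant response."""


def retry_after_timeout(
    exchange: Callable[[], dict],  # Hypothetical: repeats the code exchange.
    is_linked: Callable[[], bool],  # Hypothetical: checks the link's status.
    scopes: set[str],
) -> tuple[str, Optional[dict]]:
    """Retry the exchange once, and return the next action and any response."""
    try:
        # If the first try never arrived, the code still works.
        return "store_response", exchange()
    except InvalidGrant:
        pass  # The retry changed nothing, so check the link's status.

    if not is_linked():
        return "restart_from_pushed_request", None
    if "offline_access" in scopes:
        return "link_customer_again", None
    return "approve_again_same_scope", None


def code_already_used() -> dict:
    raise InvalidGrant


action, response = retry_after_timeout(
    code_already_used, lambda: True, {"billing:attribution"}
)
print(action)  # approve_again_same_scope
```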

### If you have a profile for each person

You might already have a user profile for each person who uses your product, and several of them might work for one customer. Only one profile can link each organization, so Anthropic recommends that you create one more profile for the customer’s organization and link that one. Then, the profile ID that you send depends on who pays:

* **Requests that the customer pays for:** Send the ID of the customer’s profile. To also tell Anthropic which person a request comes from, send an opaque ID for the person in `metadata.user_id`, never a name, email address, or phone number. See [Identify one person within a company](https://platform.claude.com/docs/en/manage-claude/user-profiles#identify-individual-users-within-a-company).
* **Requests that you pay for:** You can keep sending the person’s own profile ID.
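
The following sketch picks the profile ID by who pays. It derives the opaque ID with a keyed hash (HMAC-SHA256), which is one option among others, such as a random ID that you store. The function names, the secret, the person’s profile ID, and the internal ID are hypothetical.

```python
import hashlib
import hmac


def opaque_user_id(secret: bytes, internal_id: str) -> str:
    """Return a stable ID that doesn't reveal who the person is."""
    return hmac.new(secret, internal_id.encode(), hashlib.sha256).hexdigest()


def billing_fields(
    customer_pays: bool,
    customer_profile_id: str,
    person_profile_id: str,
    person_opaque_id: str,
) -> dict:
    """Return the billing fields to add to a request."""
    fields = {"betas": ["user-profiles-billing-2026-10-01"]}
    if customer_pays:
        # Name the linked profile, and identify the person separately.
        fields["user_profile_id"] = customer_profile_id
        fields["metadata"] = {"user_id": person_opaque_id}
        bill_to = "user_profile"
    else:
        fields["user_profile_id"] = person_profile_id
        bill_to = "self"
    fields["billing_policy"] = {"type": "billing_policy", "bill_to": bill_to}
    return fields


# Hypothetical values. Load a real secret from your secret store.
person_id = opaque_user_id(b"example-secret", "employee-42")
fields = billing_fields(True, "uprof_01HV9Z", "uprof_example_person", person_id)
print(fields["user_profile_id"])  # uprof_01HV9Z
```

With the Python SDK, you could pass the result to `client.beta.messages.create` as `**fields`. A keyed hash keeps the ID stable for each person, and someone without the secret can’t recompute it from a guessed internal ID.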

### If you resell API access

If your organization resells API access, also send `"access_type": "passthrough"` when you create the customer’s profile. The samples leave `access_type` out, which creates an `application` profile. For the two types, see [Decide who gets a profile](https://platform.claude.com/docs/en/manage-claude/user-profiles#decide-who-gets-a-profile).
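
As a minimal sketch, you could add the field only when it applies. The function name is hypothetical, and `example_field` stands in for the fields that your profile request already sends.

```python
import json


def profile_body(base: dict, resells_api_access: bool) -> dict:
    """Return a copy of the request body, with access_type set if you resell."""
    body = dict(base)
    if resells_api_access:
        body["access_type"] = "passthrough"
    # Without access_type, the request creates an application profile.
    return body


base = {"example_field": "value"}  # Hypothetical placeholder field.
print(json.dumps(profile_body(base, resells_api_access=True)))
# {"example_field": "value", "access_type": "passthrough"}
```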

### If a customer approves again

A customer approves again when you send them to the approval page for a profile that already has a connection. What the code exchange does depends on the connection’s scopes and the scopes of the new approval:

| The customer approves | What the code exchange does | What you do |
| ----- | ----- | ----- |
| `billing:attribution` again | Returns the same connection ID and a new access token | Store the new access token |
| `billing:attribution offline_access` again | Returns `invalid_grant`, and the connection stays as it was | To get new OAuth tokens, [unlink the customer and have them link again](https://platform.claude.com/docs/en/manage-claude/oauth-apps/linked-billing/manage-customers#link-a-customer-again) |
| Other scopes, such as `offline_access` added to `billing:attribution` | Ends the earlier connection and its OAuth tokens, then makes a new connection with a new ID | Store the new connection ID and OAuth tokens |
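
Because the outcome depends on the two sets of scopes, you can predict it before you redirect the customer. This sketch assumes that you stored the connection’s scopes as a space-separated string and that scope order doesn’t matter. The function and outcome names are hypothetical.

```python
def reapproval_outcome(connection_scopes: str, new_scopes: str) -> str:
    """Predict what the code exchange does for an already linked profile."""
    # Assumption: order doesn't matter, so compare the scopes as sets.
    current = set(connection_scopes.split())
    requested = set(new_scopes.split())

    if current != requested:
        return "new_connection"  # Store the new ID and OAuth tokens.
    if "offline_access" in requested:
        return "invalid_grant"  # Unlink, then link again.
    return "same_connection"  # Store the new access token.


both = "billing:attribution offline_access"
print(reapproval_outcome("billing:attribution", both))  # new_connection
print(reapproval_outcome(both, both))  # invalid_grant
```

When the prediction is `invalid_grant`, unlinking first saves the customer an approval whose code exchange would fail.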

If the exchange for a change of scopes fails with a 5xx response, the earlier connection might already have ended. In that case, requests that you bill to the customer are refused until a new exchange succeeds. To recover:

1. Send the customer to approve again with the new scopes.
2. If that exchange returns `invalid_grant`, [unlink the customer and have them link again](https://platform.claude.com/docs/en/manage-claude/oauth-apps/linked-billing/manage-customers#link-a-customer-again).
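
One way to track this recovery is a flag on your own record of the link. In this sketch, the `Link` record and the action names are hypothetical, and it assumes that a successful exchange returns HTTP 200. Pausing billed requests while `recovering` is set is a design choice, not a requirement.

```python
from dataclasses import dataclass
from typing import Optional


@dataclass
class Link:
    """Hypothetical record of a customer's link in your own database."""

    recovering: bool = False  # True after a 5xx, until an exchange succeeds.


def after_scope_change(link: Link, status: int, error: Optional[str] = None) -> str:
    """Update the record after a code exchange, and return the next action."""
    if status == 200:  # Assumption: success is HTTP 200.
        link.recovering = False
        return "store_new_connection"
    if 500 <= status <= 599:
        # The earlier connection might have ended, so get a new approval.
        link.recovering = True
        return "approve_again"
    if error == "invalid_grant" and link.recovering:
        return "unlink_and_link_again"
    return "handle_other_error"


link = Link()
print(after_scope_change(link, 503))  # approve_again
print(after_scope_change(link, 400, "invalid_grant"))  # unlink_and_link_again
```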

### For agents

* If the pushed authorization request fails, don’t redirect the browser.
* When you send a request with `bill_to: "user_profile"`, record it in your own logs: no response says who paid.
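
A thin wrapper is one way to keep that log. In this sketch, `create` stands in for a call such as `client.beta.messages.create`, and the wrapper, the `record` callback, and the log fields are hypothetical.

```python
from datetime import datetime, timezone
from typing import Any, Callable


def create_and_record(
    create: Callable[..., Any],
    record: Callable[[dict], None],  # Hypothetical: writes to your own log.
    **params: Any,
) -> Any:
    """Log each request billed to a customer, then send it."""
    if params.get("billing_policy", {}).get("bill_to") == "user_profile":
        # Log before sending, so a request that times out is still recorded.
        record(
            {
                "sent_at": datetime.now(timezone.utc).isoformat(),
                "user_profile_id": params.get("user_profile_id"),
                "model": params.get("model"),
            }
        )
    return create(**params)


log: list[dict] = []
create_and_record(
    lambda **params: None,  # Stand-in for the real API call.
    log.append,
    model="claude-opus-5-6",
    user_profile_id="uprof_01HV9Z",
    billing_policy={"type": "billing_policy", "bill_to": "user_profile"},
)
print(log[0]["user_profile_id"])  # uprof_01HV9Z
```

Because it logs first, the wrapper records attempts, including requests that later fail.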

## Next steps

<CardGroup cols={1}>
  <Card title="What your customers see" icon="browser" href="https://platform.claude.com/docs/en/manage-claude/oauth-apps/linked-billing/what-your-customers-see">
    The approval page, spend caps, and emails that your customers see, so that you can support them
  </Card>
</CardGroup>