---
title: Linked billing
url: https://platform.claude.com/docs/en/manage-claude/oauth-apps/linked-billing
description: Learn who pays, which customers are eligible, and whose terms apply so that you can decide whether Linked billing fits your business.
featureMetadata:
  status: beta
  betaHeader: user-profiles-billing-2026-10-01
  supportedModels:
    - claude-fable-5-2
    - claude-mythos-5-2
    - claude-fable-5-1
    - claude-mythos-5-1
    - claude-fable-5
    - claude-mythos-5
    - claude-mythos-preview
    - claude-opus-5-6
    - claude-opus-5-5
    - claude-opus-5
    - claude-sonnet-5-6
    - claude-sonnet-5-5
    - claude-sonnet-5
    - claude-haiku-5-5
    - claude-haiku-4-5-20251001
    - claude-opus-4-8
    - claude-opus-4-7
    - claude-opus-4-6
    - claude-sonnet-4-6
    - claude-opus-4-5-20251101
  supportedPlatforms:
    Claude API:
      availability: beta
      note: Only requests that send `billing_policy` need the beta header.
---

<Warning>
  Claude Platform OAuth is a Beta Service: prerelease software provided under your agreement with Anthropic, such as the [Commercial Terms of Service](https://www.anthropic.com/legal/commercial-terms), and the [Service Specific Terms](https://www.anthropic.com/legal/service-specific-terms). Endpoints, parameters, and behavior can change during the beta. It might not be suitable for production use.
</Warning>

Linked billing lets your customers pay for the Claude usage in your product through their own Claude organization. It’s a feature of [Claude Platform OAuth](https://platform.claude.com/docs/en/manage-claude/oauth-apps/overview), so it works through an [OAuth app](https://platform.claude.com/docs/en/manage-claude/oauth-apps/overview#your-oauth-app) that you register for your product. A customer links their organization to your app once. After that, you choose on each Claude API request whether you or the customer pays.

## How it works

Suppose Acme uses your product and already pays Anthropic for its own Claude usage. You create a [user profile](https://platform.claude.com/docs/en/manage-claude/user-profiles) for Acme: a record in your organization that stands for that customer. Someone at Acme clicks the [Link your Claude organization button](https://platform.claude.com/docs/en/manage-claude/oauth-apps/buttons#linked-billing) in your product. On Claude’s approval page, they approve your app, which requires the Admin or Billing role in Acme’s Claude organization. They can also set a monthly [spend cap](https://platform.claude.com/docs/en/manage-claude/oauth-apps/linked-billing/what-your-customers-see#spend-caps) for your app.

From then on, your back end sends Acme’s Claude API requests as your app’s [operator service account](https://platform.claude.com/docs/en/manage-claude/oauth-apps/linked-billing/set-up-your-app#service-account), a non-human account in your Claude organization. Only that account can bill linked customers. A customer’s own OAuth access token counts as that account, but a request sent with that token can bill only that customer. Your back end marks the requests that Acme pays for, and Anthropic bills those to Acme’s organization, not to yours, at Acme’s own rates. The [Linked Billing Beta Terms](https://www.anthropic.com/legal/linked-billing-terms) set out how customers are charged.

### How a connection starts and ends

Linking creates a connection, which ties the customer’s Claude organization to their user profile. The connection belongs to the customer’s organization, not to the person who approved it, so it stays if that person leaves. These are the usual ways a connection ends:

* The customer unlinks your app.
* An Admin of your organization unlinks the customer in the Claude Console.
* Your back end ends the connection through the API.

There are also [less common ways a connection ends](https://platform.claude.com/docs/en/manage-claude/oauth-apps/linked-billing/what-your-customers-see#after-linking). Anthropic doesn’t tell you when a customer unlinks, so [check whether customers are still linked](https://platform.claude.com/docs/en/manage-claude/oauth-apps/linked-billing/manage-customers#check-a-links-status).
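Because no notification arrives when a customer unlinks, one option is a periodic job that rechecks every profile you bill. This is a minimal sketch: `split_by_link_status`, the `is_linked` callback, and the profile IDs are hypothetical, and `is_linked` stands in for whatever status check your back end performs.

```python
from typing import Callable, Iterable


def split_by_link_status(
    profile_ids: Iterable[str],
    is_linked: Callable[[str], bool],
) -> tuple[list[str], list[str]]:
    """Return (still linked, no longer linked) user profile IDs."""
    linked: list[str] = []
    unlinked: list[str] = []
    for profile_id in profile_ids:
        # Assumption: is_linked is your own wrapper around the link status check.
        if is_linked(profile_id):
            linked.append(profile_id)
        else:
            unlinked.append(profile_id)
    return linked, unlinked


# Hypothetical statuses that stand in for real lookups.
stub_status = {"profile-acme": True, "profile-globex": False}
linked, unlinked = split_by_link_status(stub_status, lambda pid: stub_status[pid])
print(unlinked)  # ['profile-globex']
```

For each profile in `unlinked`, you might stop billing that customer and prompt them to link again.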

### Choose who pays on each request

Each request that your operator service account sends for a linked customer names the customer’s user profile in the `anthropic-user-profile-id` header. The request body decides who pays:

* **The customer pays** when the body’s [`billing_policy`](https://platform.claude.com/docs/en/manage-claude/oauth-apps/linked-billing/link-and-bill-a-customer#bill-a-request) field sets `bill_to` to `user_profile`.
* **You pay** when `bill_to` is `self` or when the body has no `billing_policy`.

You can therefore bill some of a customer’s usage to them and pay for the rest yourself. A request sent with the customer’s own access token instead bills only that customer: see [Use a separate credential for each customer](https://platform.claude.com/docs/en/manage-claude/oauth-apps/linked-billing/credential-for-each-customer).

If Anthropic has [limited your organization to billing customers](https://platform.claude.com/docs/en/manage-claude/oauth-apps/linked-billing#limited-to-billing-customers), you can’t pay for requests yourself.
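The following sketch shows how the header and the body field could fit together on a Messages API request. `billing_policy` is a JSON object that contains `type` and `bill_to`. The `build_request` helper and the profile ID are hypothetical, and authentication as the operator service account is left out.

```python
import json

BILLING_BETA = "user-profiles-billing-2026-10-01"


def build_request(profile_id: str, prompt: str, customer_pays: bool) -> tuple[dict, dict]:
    """Hypothetical helper: return (headers, body) for POST /v1/messages."""
    # Authentication headers are omitted from this sketch.
    headers = {
        "content-type": "application/json",
        "anthropic-version": "2026-10-21",
        "anthropic-user-profile-id": profile_id,
    }
    body = {
        "model": "claude-sonnet-4-6",
        "max_tokens": 1024,
        "messages": [{"role": "user", "content": prompt}],
    }
    if customer_pays:
        # Only requests that send billing_policy need the beta header.
        headers["anthropic-beta"] = BILLING_BETA
        # bill_to is nested inside the billing_policy object, next to type.
        body["billing_policy"] = {"type": "billing_policy", "bill_to": "user_profile"}
    # Otherwise the body has no billing_policy, so you pay.
    return headers, body


# "profile-acme" is a hypothetical user profile ID.
headers, body = build_request("profile-acme", "Summarize this ticket.", customer_pays=True)
print(json.dumps(body["billing_policy"]))  # {"type": "billing_policy", "bill_to": "user_profile"}
```

The profile header is present in both cases, so only the body and the beta header change when you switch who pays.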

### When a request is refused

If Anthropic can’t bill the customer for a request, the Claude API refuses the request. It never bills you instead. These are the usual causes:

* The customer reached the spend cap that they set for your app, or their organization reached its monthly spend limit.
* No credit on the customer’s account can pay for the request.
* The connection has ended.

You can send a refused request again as one that you pay for. For each refusal and its fix, see [Linked billing errors](https://platform.claude.com/docs/en/manage-claude/oauth-apps/linked-billing/errors).
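Since the API never falls back to billing you, any fallback has to be explicit in your code. This is a minimal sketch under stated assumptions: `send`, `BillingRefused`, and `allow_self_pay` are hypothetical names, and your own HTTP layer is assumed to raise `BillingRefused` when it recognizes a billing refusal.

```python
from typing import Callable


class BillingRefused(Exception):
    """Hypothetical: raised by your HTTP layer for a billing refusal."""


def send_with_fallback(
    body: dict, send: Callable[[dict], dict], allow_self_pay: bool
) -> dict:
    """Send the request; if billing the customer is refused, optionally pay yourself."""
    try:
        return send(body)
    except BillingRefused:
        bill_to = body.get("billing_policy", {}).get("bill_to")
        if bill_to != "user_profile" or not allow_self_pay:
            raise
        # A body without billing_policy is billed to your organization.
        retry = {key: value for key, value in body.items() if key != "billing_policy"}
        return send(retry)


def stub_send(body: dict) -> dict:
    """Hypothetical transport that refuses every request with a billing_policy."""
    if "billing_policy" in body:
        raise BillingRefused()
    return {"paid_by": "self"}


request = {
    "model": "claude-sonnet-4-6",
    "billing_policy": {"type": "billing_policy", "bill_to": "user_profile"},
}
print(send_with_fallback(request, stub_send, allow_self_pay=True))  # {'paid_by': 'self'}
```

Making the fallback opt-in keeps a customer’s exhausted spend cap from silently becoming your cost.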

## When to use it

Linked billing fits a product whose users are mostly Claude Platform customers with their own Claude organization. To offer it, your own organization must pay Anthropic directly, through prepaid credits or invoiced billing.

The following requests can’t be billed to a customer. To serve them, send them as requests that you pay for:

* Requests for a customer whose organization [can’t be billed this way](https://platform.claude.com/docs/en/manage-claude/oauth-apps/linked-billing#eligible-customers)
* Requests to an [endpoint that can’t bill a customer](https://platform.claude.com/docs/en/manage-claude/oauth-apps/linked-billing#which-endpoints-can-bill-a-customer)

### Eligible customers

You can bill a customer through Linked billing only if their Claude organization pays Anthropic directly for its API usage, through prepaid credits or invoiced billing. These organizations can’t be billed this way:

* Organizations billed through a cloud marketplace (AWS, Google Cloud, or Azure)
* Organizations that have only a Claude subscription with no Claude API access of their own

An organization that has only a Claude subscription can’t link your app. An organization billed through a cloud marketplace is refused either when it tries to link or on every request that you bill to it. A completed link therefore doesn’t prove that an organization can be billed.
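The eligibility rules can be sketched as a check that runs before you offer the link button. The `PaymentRoute` values are hypothetical labels, and the sketch assumes that you learn the route from the customer (for example, during onboarding), not from the Claude API.

```python
from enum import Enum


class PaymentRoute(Enum):
    """Hypothetical labels for how a customer's organization pays for Claude."""

    PREPAID_CREDITS = "prepaid_credits"
    INVOICED = "invoiced"
    CLOUD_MARKETPLACE = "cloud_marketplace"  # AWS, Google Cloud, or Azure
    SUBSCRIPTION_ONLY = "subscription_only"  # no Claude API access of their own


# Only organizations that pay Anthropic directly for API usage are eligible.
DIRECT_ROUTES = {PaymentRoute.PREPAID_CREDITS, PaymentRoute.INVOICED}


def is_eligible(route: PaymentRoute) -> bool:
    """Assumption: route is self-reported by the customer."""
    return route in DIRECT_ROUTES


print(is_eligible(PaymentRoute.CLOUD_MARKETPLACE))  # False
```

A self-reported route can be wrong, so still handle refusals on the requests themselves.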

### Which credits can pay

Not all credit can pay for a request that an app bills to a customer. What can pay depends on the organization that’s billed:

* **When your app bills a customer:** the customer’s organization
* **When another company’s app bills you:** your own organization

Credit bought in the Claude Console for the billed organization can pay for these requests. If that organization has invoiced billing, it’s invoiced for them.

Some promotional credits from Anthropic can’t pay for these requests. These include the monthly API credits that come with Claude Max, Ultra, and Team plans. Credits from Anthropic’s partner, VC, and startup programs aren’t eligible either.

When nothing on the billed organization’s account can pay for a request, the Claude API can refuse it with a 402 status code. The response doesn’t say whether a lack of credit or a spend limit caused the refusal. See [`linked_organization_spend_limit_reached`](https://platform.claude.com/docs/en/manage-claude/oauth-apps/linked-billing/errors#linked-organization-spend-limit-reached).
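Because the 402 doesn’t identify the cause, a message to your customer is more useful if it names every possibility. This sketch is one way to do that; the `customer_notice` helper and its wording are hypothetical.

```python
from typing import Optional


def customer_notice(status_code: int, customer_pays: bool) -> Optional[str]:
    """Hypothetical helper: return text to show the customer, or None."""
    if status_code != 402 or not customer_pays:
        return None
    # The response doesn't distinguish the causes, so list all of them.
    return (
        "Your Claude organization couldn't be billed for this request. "
        "Check its credit balance, its monthly spend limit, "
        "and the spend cap you set for this app."
    )


print(customer_notice(200, customer_pays=True))  # None
```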

### Which endpoints can bill a customer

| Endpoint | Can bill a customer |
| ----- | ----- |
| The Messages API (`/v1/messages`) | Yes, except with [billable code execution](https://platform.claude.com/docs/en/manage-claude/oauth-apps/linked-billing#if-you-use-code-execution) |
| OpenAI SDK compatibility (`/v1/chat/completions`) | Yes |
| [Message Batches](https://platform.claude.com/docs/en/manage-claude/oauth-apps/linked-billing#if-you-use-message-batches) | No |
| Claude Managed Agents | No |

To ask for another endpoint, contact [Anthropic support](https://support.claude.com/en/articles/9015913-how-to-get-support).
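The endpoint table can be sketched as an allowlist that your back end checks before it marks a request for the customer. The `can_bill_customer` helper is hypothetical, and it assumes that you already know whether a request uses billable code execution.

```python
# The endpoints that the table lists as able to bill a customer.
BILLABLE_PATHS = {"/v1/messages", "/v1/chat/completions"}


def can_bill_customer(path: str, uses_billable_code_execution: bool = False) -> bool:
    """Hypothetical helper: True if the request may set bill_to to user_profile."""
    if uses_billable_code_execution:
        return False
    # Anything not on the allowlist (such as Message Batches) can't bill a customer.
    return path in BILLABLE_PATHS


print(can_bill_customer("/v1/messages/batches"))  # False
```

An allowlist fails safely: an endpoint that you haven’t reviewed is treated as unable to bill a customer.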

## Whose terms and limits apply

<Warning>
  Don’t offer Linked billing to a customer that needs HIPAA, FERPA, or customer-managed encryption key coverage for this usage.
</Warning>

Requests that you bill to a customer still run in your organization. This table shows which settings apply to them:

| Setting | Applies to these requests |
| ----- | ----- |
| Your rate limits, usage tier, model access, and [service tier](https://platform.claude.com/docs/en/api/service-tiers) | Yes |
| Your usage tier’s [monthly spend cap](https://platform.claude.com/docs/en/api/rate-limits#spend-limits) | Yes |
| Your data retention and encryption keys | Yes |
| The customer’s [zero data retention (ZDR)](https://platform.claude.com/docs/en/manage-claude/api-and-data-retention#zero-data-retention-zdr-scope), business associate agreement (BAA), customer-managed encryption keys (CMEK), and IP allowlist | No |
| The customer’s spend cap for your app and their organization’s monthly spend limit | Yes |
| The spend limits you set for your organization and its workspaces | No |

Once your organization reaches its usage tier’s monthly spend cap, the Claude API refuses all of your organization’s requests, including ones that bill a customer: see [`enforced_spend_limit_reached`](https://platform.claude.com/docs/en/manage-claude/oauth-apps/linked-billing/errors#enforced-spend-limit-reached). Usage that you bill to a customer doesn’t count toward that cap.
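The spend rows of the table can be modeled to see which limits block which requests. This is an illustrative sketch, not how Anthropic enforces limits: the `Limit` class, the limit names, and the amounts are hypothetical, and it assumes that the limits you set still apply to requests that you pay for.

```python
from dataclasses import dataclass


@dataclass
class Limit:
    """Hypothetical monthly limit, in whole dollars."""

    spent: int
    cap: int

    @property
    def reached(self) -> bool:
        return self.spent >= self.cap


def blocking_limits(customer_pays: bool, limits: dict[str, Limit]) -> list[str]:
    """Return the names of the reached limits that apply to a request."""
    # The usage tier cap applies no matter who pays.
    applicable = ["your_tier_cap"]
    if customer_pays:
        applicable += ["customer_app_cap", "customer_org_limit"]
    else:
        # Assumption: limits that you set apply to requests that you pay for.
        applicable += ["your_own_limit"]
    return [name for name in applicable if limits[name].reached]


# Hypothetical amounts: only the limit that you set yourself is reached.
limits = {
    "your_tier_cap": Limit(spent=400, cap=1000),
    "your_own_limit": Limit(spent=400, cap=400),
    "customer_app_cap": Limit(spent=50, cap=200),
    "customer_org_limit": Limit(spent=300, cap=500),
}
print(blocking_limits(True, limits))  # []
print(blocking_limits(False, limits))  # ['your_own_limit']
```

In this model, a limit that you set yourself doesn’t stop requests that bill a customer, but a reached `your_tier_cap` stops both kinds.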

## What you may bill

Bill a customer only for the usage that they direct you to make: the Claude usage that the customer and their users cause in your product. Don’t bill them for your own usage, such as testing, evaluations, or work for other customers. The Claude API can’t check this for you, so it’s your responsibility. You accept the [Linked Billing Beta Terms](https://www.anthropic.com/legal/linked-billing-terms) when you create your app.
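One way to enforce this rule yourself is to record the origin of each piece of work and derive `bill_to` from it. This is a minimal sketch; the `Job` record, its fields, and the customer names are hypothetical.

```python
from dataclasses import dataclass
from typing import Optional


@dataclass
class Job:
    """Hypothetical record of one unit of Claude usage in your product."""

    purpose: str  # for example "customer_work", "testing", or "evaluation"
    caused_by: Optional[str]  # the customer whose users caused it, if any


def choose_bill_to(job: Job, profile_owner: str) -> str:
    """Bill the profile only for work that its own customer caused."""
    if job.purpose == "customer_work" and job.caused_by == profile_owner:
        return "user_profile"
    # Testing, evaluations, and other customers' work aren't billed to this profile.
    return "self"


print(choose_bill_to(Job("customer_work", "acme"), "acme"))  # user_profile
print(choose_bill_to(Job("evaluation", None), "acme"))  # self
```

Defaulting to `self` means that unlabeled work costs you rather than the customer.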

## Who supports the customer

You support your customers for everything about your app, including the Claude usage that you bill to them. Anthropic gives them only [the approval page and the Linked platforms page](https://platform.claude.com/docs/en/manage-claude/oauth-apps/linked-billing/what-your-customers-see) in their Claude Console. All other questions about your app come to you, so tell your customers how to reach you.

## Rules and special cases

Some features can’t bill a customer, and some treat `billing_policy` in their own way.

### If Anthropic limits your organization to billing customers

An organization that is *limited to billing customers* must bill every model request to a linked user profile. Anthropic sets this limit on some organizations that pass Claude API access on to their customers. The limit has these effects:

* **Model requests that don’t bill a user profile:** The Claude API refuses them with [`linked_billing_required`](https://platform.claude.com/docs/en/manage-claude/oauth-apps/linked-billing/errors#linked-billing-required). Any advice on this page to pay for a request yourself doesn’t apply to your organization.
* **Access type:** You can bill only user profiles whose `access_type` is `passthrough`. Requests that bill an `application` profile get `linked_billing_required`.
* **Features that can’t bill a customer:** You can’t use anything that the [endpoint table](https://platform.claude.com/docs/en/manage-claude/oauth-apps/linked-billing#which-endpoints-can-bill-a-customer) lists as unable to bill a customer.
* **Testing:** While your app’s status is **Testing**, you can bill a user profile that is linked to the organization that owns the app. With any other status, those requests get `linked_billing_required`.
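These four effects can be sketched as a single preflight check. The `allowed_under_limit` helper and its parameters are hypothetical, and the check covers only this limit, not other reasons for refusal such as spend caps.

```python
def allowed_under_limit(
    bill_to: str,
    access_type: str,
    endpoint_can_bill: bool,
    linked_to_app_owner: bool,
    app_status: str,
) -> bool:
    """Hypothetical preflight check for an organization limited to billing customers."""
    if bill_to != "user_profile":
        return False  # every model request must bill a linked user profile
    if access_type != "passthrough":
        return False  # application profiles can't be billed
    if not endpoint_can_bill:
        return False  # for example, Message Batches
    if linked_to_app_owner and app_status != "Testing":
        return False  # billing the app owner's organization works only in Testing
    return True


print(allowed_under_limit("user_profile", "passthrough", True, True, "Testing"))  # True
print(allowed_under_limit("self", "passthrough", True, False, "Testing"))  # False
```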

To ask about the limit, contact [Anthropic support](https://support.claude.com/en/articles/9015913-how-to-get-support) or your Anthropic account team if you have one.

### If you use Message Batches

Send the requests in a [message batch](https://platform.claude.com/docs/en/build-with-claude/batch-processing) as ones that you pay for: with `bill_to` set to `self` or without `billing_policy`. They’re billed to you as usual. A request in a batch that’s marked for the customer is refused. Its result is `errored` with an `invalid_request_error`, and nobody is billed for it. The batch’s other requests run as usual.
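If you reuse Messages API bodies in a batch, you can remove the field as you assemble the batch. This sketch assumes that `billing_policy` would otherwise travel inside each request’s `params`; the `to_batch_requests` helper and the custom IDs are hypothetical.

```python
def to_batch_requests(bodies: dict[str, dict]) -> list[dict]:
    """Hypothetical helper: build batch entries that you pay for."""
    requests = []
    for custom_id, body in bodies.items():
        # Assumption: billing_policy sits beside the other Messages parameters.
        # Dropping it bills the request to you instead of getting it refused.
        params = {key: value for key, value in body.items() if key != "billing_policy"}
        requests.append({"custom_id": custom_id, "params": params})
    return requests


bodies = {
    "ticket-1": {
        "model": "claude-sonnet-4-6",
        "max_tokens": 256,
        "messages": [{"role": "user", "content": "Summarize this ticket."}],
        "billing_policy": {"type": "billing_policy", "bill_to": "user_profile"},
    }
}
batch = to_batch_requests(bodies)
print(sorted(batch[0]["params"]))  # ['max_tokens', 'messages', 'model']
```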

### If you use code execution

A request that bills a customer can’t use [billable code execution features](https://platform.claude.com/docs/en/about-claude/pricing#code-execution-tool): the API refuses it with a 400 status code. Send such requests as ones that you pay for.
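To avoid the 400, you could inspect the request’s tools before you send it. This sketch is deliberately cautious: it pays for every request that has a tool whose `type` starts with `code_execution`, which might be broader than the pricing rules. The helper name in the example is hypothetical.

```python
def pay_yourself_if_code_execution(body: dict) -> dict:
    """Hypothetical helper: drop billing_policy when code execution is present."""
    # Match any tool type that starts with "code_execution".
    uses_code_execution = any(
        tool.get("type", "").startswith("code_execution")
        for tool in body.get("tools", [])
    )
    if not uses_code_execution:
        return body
    # Without billing_policy, your organization pays for the request.
    return {key: value for key, value in body.items() if key != "billing_policy"}


request = {
    "tools": [{"type": "code_execution_20260521", "name": "code_execution"}],
    "billing_policy": {"type": "billing_policy", "bill_to": "user_profile"},
}
print("billing_policy" in pay_yourself_if_code_execution(request))  # False
```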

### If you count tokens

When the request has the `user-profiles-billing-2026-10-01` beta header, the token counting endpoint (`/v1/messages/count_tokens`) accepts the `billing_policy` field and ignores it. You don’t need to remove the field before you count tokens.
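The following sketch derives a token counting request from a Messages API body and adds the beta header only when `billing_policy` is present. The `to_count_request` helper is hypothetical, and the list of fields to copy is an assumption to check against the token counting reference.

```python
BILLING_BETA = "user-profiles-billing-2026-10-01"

# Assumption: these fields carry over; generation-only ones such as max_tokens don't.
COPIED_FIELDS = ("model", "messages", "system", "tools", "billing_policy")


def to_count_request(body: dict) -> tuple[dict, dict]:
    """Hypothetical helper: (extra headers, body) for /v1/messages/count_tokens."""
    count_body = {key: body[key] for key in COPIED_FIELDS if key in body}
    extra_headers = {}
    if "billing_policy" in count_body:
        # The endpoint accepts (and ignores) the field when this header is present.
        extra_headers["anthropic-beta"] = BILLING_BETA
    return extra_headers, count_body


message_body = {
    "model": "claude-sonnet-4-6",
    "max_tokens": 1024,
    "messages": [{"role": "user", "content": "Summarize this ticket."}],
    "billing_policy": {"type": "billing_policy", "bill_to": "user_profile"},
}
extra_headers, count_body = to_count_request(message_body)
print(list(count_body))  # ['model', 'messages', 'billing_policy']
```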

## Availability

Linked billing is in beta on every model.

### API support

#### Claude API

| API | Status | Models |
| ----- | ----- | ----- |
| [Messages API](https://platform.claude.com/docs/en/build-with-claude/working-with-messages) | Beta<sup>1</sup> | [All models](https://platform.claude.com/docs/en/models/overview) |

1. Only requests that send `billing_policy` need the beta header.

### Required beta headers

[Beta headers overview](https://platform.claude.com/docs/en/api/beta-headers)

Beta headers allow you to access experimental features and new model capabilities before they become part of the standard API.

* `user-profiles-billing-2026-10-01`