---
title: Linked billing errors
url: https://platform.claude.com/docs/en/manage-claude/oauth-apps/linked-billing/errors
description: Find what to do about each error that linking or billing a customer can return, with its causes in the order to check them.
featureMetadata:
  status: beta
  betaHeader: user-profiles-billing-2026-10-01
  supportedModels:
    - claude-fable-5-2
    - claude-mythos-5-2
    - claude-fable-5-1
    - claude-mythos-5-1
    - claude-fable-5
    - claude-mythos-5
    - claude-mythos-preview
    - claude-opus-5-6
    - claude-opus-5-5
    - claude-opus-5
    - claude-sonnet-5-6
    - claude-sonnet-5-5
    - claude-sonnet-5
    - claude-haiku-5-5
    - claude-haiku-4-5-20251001
    - claude-opus-4-8
    - claude-opus-4-7
    - claude-opus-4-6
    - claude-sonnet-4-6
    - claude-opus-4-5-20251101
  supportedPlatforms:
    Claude API:
      availability: beta
      note: Only requests that send `billing_policy` need the beta header.
---

<Warning>
  Claude Platform OAuth is a Beta Service: prerelease software provided under your agreement with Anthropic, such as the [Commercial Terms of Service](https://www.anthropic.com/legal/commercial-terms), and the [Service Specific Terms](https://www.anthropic.com/legal/service-specific-terms). Endpoints, parameters, and behavior can change during the beta. It might not be suitable for production use.
</Warning>

This page covers the errors that `auth.claude.com` returns while linking and the errors that the Claude API returns while billing. It doesn’t cover a [failed refresh](https://platform.claude.com/docs/en/manage-claude/oauth-apps/linked-billing/credential-for-each-customer#if-a-refresh-fails).

## While linking

These errors arrive on your redirect URI or from the code exchange. A connection is the record that ties a customer’s Claude organization to one of your [user profiles](https://platform.claude.com/docs/en/manage-claude/user-profiles). In each case, no connection is made. For the standard OAuth errors, see [OAuth endpoints and parameters](https://platform.claude.com/docs/en/manage-claude/oauth-apps/endpoints-and-parameters#errors).

### `access_denied`

First, check your app: causes 3 and 4 in the following list are yours to fix.

Otherwise, tell the person that linking didn’t complete, and don’t assume that they declined. Ask them to check which Claude account they signed in with and their role in the organization they want to link. To let them try again, [send them to approve](https://platform.claude.com/docs/en/manage-claude/oauth-apps/linked-billing/link-and-bill-a-customer#send-them-to-approve) with a new pushed authorization request.

For these causes, your redirect URI receives `error=access_denied` with your `state` value:

1. The person clicked **Cancel** on an approval screen.

2. The approval page had no organization to offer, and the person clicked the button that returns to your app. That happens when:

   * the person doesn’t have the Admin or Billing role in any Claude organization
   * your app is live, and the person’s only organization is the one that owns it
   * the user profile that you sent is linked to an organization that the person can’t approve for, though you might get [`user_profile_already_linked`](https://platform.claude.com/docs/en/manage-claude/oauth-apps/linked-billing/errors#user-profile-already-linked) instead
   * the person’s only organizations are of a kind that can’t link: see [eligible customers](https://platform.claude.com/docs/en/manage-claude/oauth-apps/linked-billing#eligible-customers)

3. Your app’s **Who can link** setting reads “only” after your organization’s name. Nobody can link such an app. On its **Settings** tab, select **Any Claude user** and click **Save changes**.

4. Your app isn’t live, the person isn’t on its **Test users** list, and they clicked the button that returns to your app. [Add them as a test user](https://platform.claude.com/docs/en/manage-claude/oauth-apps/linked-billing/test-and-publish#add-test-users), or [publish the app](https://platform.claude.com/docs/en/manage-claude/oauth-apps/linked-billing/test-and-publish#publish-the-app).

For these causes, `error_description` reads `the user declined the request`, so it can’t tell you which one happened. If it reads `the request cannot be approved for this organization` instead, the organization that the person selected can’t approve your app. Ask them to select another.
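
A minimal sketch of this branching in a callback handler, assuming the parameters arrive in the redirect URI’s query string. The function name and the action labels are hypothetical.

```python
from urllib.parse import parse_qs, urlsplit

ORG_CANNOT_APPROVE = "the request cannot be approved for this organization"


def next_step_for_denial(callback_url: str, expected_state: str) -> str:
    """Return a hypothetical action label for a callback URL."""
    # Assumption: error, error_description, and state are query parameters.
    query = parse_qs(urlsplit(callback_url).query)

    # Ignore a callback whose state doesn't match the one that you sent.
    if query.get("state", [None])[0] != expected_state:
        return "reject_callback"
    if query.get("error", [None])[0] != "access_denied":
        return "not_access_denied"

    if query.get("error_description", [""])[0] == ORG_CANNOT_APPROVE:
        return "ask_for_another_organization"
    # Causes 1 to 4 share one description, so they share one action.
    return "check_app_then_offer_retry"
```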

### `user_profile_already_linked`

Each customer’s organization can have only one connection to your app at a time, and so can each of your profiles. `error_description` says which of these two causes applies:

1. **The organization already has a connection** through another of your profiles. In this case, `error_description` starts `This organization already has an active connection`. On your [User profiles page](https://platform.claude.com/customers/user-profiles), look for another profile of this customer that shows as **Linked**. Anthropic doesn’t show which organization a profile is linked to, so confirm with the customer that the linked organization is theirs.

   * **You find it:** Bill the customer through that profile, or [unlink that profile](https://platform.claude.com/docs/en/manage-claude/oauth-apps/linked-billing/manage-customers#unlink-a-customer) and send the customer to approve again with the profile that was refused.
   * **None of this customer’s profiles is linked:** The person might have selected an organization that belongs to another of your customers. Send them to approve again, and ask them to check which organization they select.

2. **The profile you sent already has a connection** to another organization. In this case, `error_description` starts `This user profile already has an active connection`. The person might be signed in to an account that can’t approve for the linked organization. Unlinking stops billing this profile’s customer, so first ask them whether they want to move to another organization.

   * **They want to stay:** Keep the connection. If you still need an approval, have a person with the Admin or Billing role in the linked organization approve with the same profile: see [If a customer approves again](https://platform.claude.com/docs/en/manage-claude/oauth-apps/linked-billing/link-and-bill-a-customer#if-a-customer-approves-again).
   * **They want to move:** Follow [Move a customer to another organization](https://platform.claude.com/docs/en/manage-claude/oauth-apps/linked-billing/manage-customers#move-a-customer-to-another-organization).

You can’t catch this error early: the pushed authorization request succeeds.

The error arrives in one of two places:

* **On your redirect URI:** If the person returns to your app, the redirect carries `error=user_profile_already_linked` with your `state` value. For cause 1, `auth.claude.com` has already asked them to contact you with this error code.
* **From the token endpoint:** The code exchange returns it if the conflicting connection was made after the person approved.

The error doesn’t name the profile that holds the connection.
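
One way to tell the two causes apart is to match the start of `error_description`. This sketch assumes that you’ve already read `error` and `error_description` into a dictionary, from either the redirect or the token endpoint’s response. The function name is hypothetical.

```python
from typing import Optional

# The opening words of error_description for each cause.
CAUSE_PREFIXES = {
    1: "This organization already has an active connection",
    2: "This user profile already has an active connection",
}


def already_linked_cause(params: dict) -> Optional[int]:
    """Hypothetical helper: return 1 or 2, or None if neither cause matches."""
    # Assumption: params holds the decoded error and error_description values.
    if params.get("error") != "user_profile_already_linked":
        return None
    description = params.get("error_description", "")
    for cause, prefix in CAUSE_PREFIXES.items():
        if description.startswith(prefix):
            return cause
    return None
```

Returning `None` for an unknown description lets you route that case to a person rather than unlink the wrong profile.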

### No redirect

If the person comes back to your product without a callback, send them to approve again with a new pushed authorization request. You get no callback and can’t tell these cases apart:

* The person closed the approval page.
* The `request_uri` had expired. It expires 10 minutes after you create it.
* The `request_uri` was already used. Each one works once.

In the last two cases, the approval page displays an error and doesn’t send the browser back to your app.
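
To avoid sending someone to a `request_uri` that no longer works, you might track its age and use on your side. A minimal sketch: a `request_uri` works once, so it asks for a new pushed authorization request for each click. `PendingApproval` and its fields are hypothetical.

```python
from dataclasses import dataclass

REQUEST_URI_LIFETIME_S = 10 * 60  # A request_uri expires after 10 minutes.


@dataclass
class PendingApproval:
    """Hypothetical record of one pushed authorization request."""

    request_uri: str
    created_at: float  # Seconds since the epoch, when you created the request.
    sent_to_browser: bool = False


def needs_new_request(pending: PendingApproval, now: float) -> bool:
    """Return True if you should make a new pushed authorization request."""
    expired = now - pending.created_at >= REQUEST_URI_LIFETIME_S
    # Each request_uri works once, so send a new request for each click.
    return expired or pending.sent_to_browser
```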

### `unauthorized_client` from the code exchange

Check your app’s setup in the Claude Console, fix what’s missing, and exchange the same code again. This refusal doesn’t use up the code, which lasts 5 minutes.

| Check | `error_description` | Fix |
| ----- | ----- | ----- |
| The app has an operator service account | `the client is not registered for this grant` | [Choose an operator service account](https://platform.claude.com/docs/en/manage-claude/oauth-apps/linked-billing/set-up-your-app#service-account) |
| The app has a default workspace that isn’t archived | Names the workspace problem | [Choose a default workspace](https://platform.claude.com/docs/en/manage-claude/oauth-apps/linked-billing/set-up-your-app#default-workspace) |
| The operator service account is a member of that workspace | Names the workspace problem | [Choose a workspace](https://platform.claude.com/docs/en/manage-claude/oauth-apps/linked-billing/set-up-your-app#default-workspace) that the account is a member of, such as the built-in workspace named **Default** |

A saved change can take a few minutes to reach `auth.claude.com`, so if the exchange is refused again, wait and retry. If the code expires first, send the customer to approve again.
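
After you fix the setup, the wait-and-retry step might look like this sketch. It assumes a hypothetical `exchange` function that posts the code to the token endpoint and returns the parsed JSON. The 30-second interval is an arbitrary choice, and `issued_at` can be the time that your callback received the code.

```python
import time
from typing import Callable, Optional

CODE_LIFETIME_S = 5 * 60  # The authorization code lasts 5 minutes.


def exchange_with_retry(
    exchange: Callable[[], dict],  # Hypothetical: returns the parsed response.
    issued_at: float,
    interval_s: float = 30.0,  # Assumption: an arbitrary polling interval.
    now: Callable[[], float] = time.time,
    sleep: Callable[[float], None] = time.sleep,
) -> Optional[dict]:
    """Return the first other response, or None once the code has expired."""
    while now() - issued_at < CODE_LIFETIME_S:
        result = exchange()
        # Only this refusal is retried: it doesn't use up the code.
        if result.get("error") != "unauthorized_client":
            return result
        sleep(interval_s)
    return None  # Send the customer to approve again.
```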

If the Console says that the service account no longer exists, see [If you change the service account](https://platform.claude.com/docs/en/manage-claude/oauth-apps/linked-billing/set-up-your-app#if-you-change-the-service-account). For any other cause, contact [Anthropic support](https://support.claude.com/en/articles/9015913-how-to-get-support) or your Anthropic account team if you have one.

## While billing

A request that the Claude API refuses before Claude starts a reply bills no one. The location of the error’s details depends on the endpoint:

| Endpoint | Where the error code is | Request ID header |
| ----- | ----- | ----- |
| `/v1/messages` | `error.details.error_code` | `request-id` |
| `/v1/chat/completions` | Not sent | `x-request-id` |

On `/v1/chat/completions`, the error takes another form:

* `error.type` is `invalid_request_error`.
* `error.code` holds the error type, such as `billing_error`, not one of the error codes in this page’s headings.

On that endpoint, match on the HTTP status and `error.code`. The two `402` errors look alike there, and so do the `403` errors, so follow every entry that fits. A `401` for an access token is the exception: it has the `/v1/messages` form and the `request-id` header on both endpoints.

A refusal on `/v1/messages` has this form:

```json
{
  "type": "error",
  "error": {
    "type": "billing_error",
    "message": "...",
    "details": {
      "error_code": "linked_organization_spend_limit_reached"
    }
  }
}
```

The `401` and `503` errors later on this page have no error code. On `/v1/messages`, match them on the status and `error.type`.
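
If you call both endpoints without the SDK, you can read the two forms into one record. This sketch checks the status as well as the endpoint, because a `401` for an access token uses the `/v1/messages` form on both. The function name, its parameters, and the output keys are hypothetical.

```python
def describe_refusal(endpoint: str, status: int, headers: dict, body: dict,
                     used_access_token: bool) -> dict:
    """Hypothetical helper: read either error form into one dictionary."""
    headers = {name.lower(): value for name, value in headers.items()}
    error = body.get("error") or {}

    # A 401 for an access token has the /v1/messages form on both endpoints.
    if endpoint == "/v1/messages" or (status == 401 and used_access_token):
        error_type = error.get("type")
        error_code = (error.get("details") or {}).get("error_code")
        request_id = headers.get("request-id")
    else:
        # /v1/chat/completions puts the error type in error.code and sends no error code.
        error_type = error.get("code")
        error_code = None
        request_id = headers.get("x-request-id")

    return {
        "status": status,
        "error_type": error_type,
        "error_code": error_code,
        "message": error.get("message"),
        "request_id": request_id,
    }
```

When `error_code` is `None`, fall back to `status` and `error_type`.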

In the Anthropic SDK, catch the error class for the HTTP status, then read the error code from it. The names depend on the language:

| Language | Error code | Class for a `402` | Class for a `403` |
| ----- | ----- | ----- | ----- |
| Python | `error_code` | `PaymentRequiredError` | `PermissionDeniedError` |
| TypeScript | `errorCode` | `PaymentRequiredError` | `PermissionDeniedError` |
| C# | `ErrorCode` | `AnthropicPaymentRequiredException` | `AnthropicForbiddenException` |
| Go | `ErrorCode()` | `*anthropic.Error` | `*anthropic.Error` |
| Java | `errorCode()` | `PaymentRequiredException` | `PermissionDeniedException` |
| PHP | `getErrorCode()` | `PaymentRequiredException` | `PermissionDeniedException` |
| Ruby | `error_code` | `Anthropic::Errors::PaymentRequiredError` | `Anthropic::Errors::PermissionDeniedError` |

Outside Go, each class covers every error with its status. Go has one type, `*anthropic.Error`, for every status: check its `StatusCode`. One code can also arrive inside a streamed reply: see [`linked_organization_billing_unavailable`](https://platform.claude.com/docs/en/manage-claude/oauth-apps/linked-billing/errors#linked-organization-billing-unavailable).

Log the whole `error.message` and the request ID of each refused request.

To serve a refused customer at your own cost, send the request again [as one that you pay for](https://platform.claude.com/docs/en/manage-claude/oauth-apps/linked-billing/link-and-bill-a-customer#you-pay), with `bill_to: "self"` in `billing_policy`. Send it as your [operator service account](https://platform.claude.com/docs/en/manage-claude/oauth-apps/linked-billing/set-up-your-app#service-account), not with a customer’s access token. An organization that Anthropic has [limited to billing customers](https://platform.claude.com/docs/en/manage-claude/oauth-apps/linked-billing#limited-to-billing-customers) can’t pay for requests itself.
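
A sketch of rebuilding a refused request as one that you pay for. `billing_policy` is a top-level body field with `type` set to `"billing_policy"`, credentials travel in `authorization` or `x-api-key`, and the beta name goes in a comma-separated `anthropic-beta` header. The function name and its parameters are hypothetical.

```python
BETA = "user-profiles-billing-2026-10-01"
# The headers that carry a credential.
CREDENTIAL_HEADERS = {"authorization", "x-api-key"}


def as_self_billed(body: dict, headers: dict, operator_auth: dict,
                   limited_to_customers: bool = False):
    """Hypothetical helper: return (body, headers) for a request that you pay for."""
    if limited_to_customers:
        raise ValueError("This organization can't pay for requests itself")

    # billing_policy is a top-level field with type and bill_to.
    new_body = {**body, "billing_policy": {"type": "billing_policy", "bill_to": "self"}}

    # Drop the old credential, then add the operator service account's.
    new_headers = {name.lower(): value for name, value in headers.items()
                   if name.lower() not in CREDENTIAL_HEADERS}
    new_headers.update({name.lower(): value for name, value in operator_auth.items()})

    # A request that sends billing_policy needs the beta header.
    betas = [b.strip() for b in new_headers.get("anthropic-beta", "").split(",") if b.strip()]
    if BETA not in betas:
        betas.append(BETA)
    new_headers["anthropic-beta"] = ",".join(betas)
    return new_body, new_headers
```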

For a `402` or `403`, sending the same request again doesn’t help while the cause lasts. A new connection’s first seconds are an exception: see [`user_profile_billing_not_authorized`](https://platform.claude.com/docs/en/manage-claude/oauth-apps/linked-billing/errors#user-profile-billing-not-authorized).

A request that fits causes of both `user_profile_billing_not_authorized` and `user_profile_not_billable` can get either code. One example is a request with the wrong credential for a customer who also isn’t linked. Handle the two codes together, and if one entry’s causes don’t explain a refusal, check the other’s.

### 403 `user_profile_billing_not_authorized`

No connection lets your request bill the user profile it names. The response doesn’t say why. To tell causes 2 to 4 apart, [check whether the customer is linked](https://platform.claude.com/docs/en/manage-claude/oauth-apps/linked-billing/manage-customers#check-a-links-status) through the app you expect.

Check these causes in order:

1. **Your request.** The request must name the user profile that this customer linked. It must also authenticate as the operator service account of the app that they linked through, or with that connection’s access token. The service account of another of your apps gets this error if the customer hasn’t linked through that app. Correct the request: a new connection doesn’t help.

2. **The customer hasn’t linked through this app.** The [connection status](https://platform.claude.com/docs/en/manage-claude/oauth-apps/linked-billing/manage-customers#check-a-links-status) reads `not_connected`. A profile linked only through another of your apps, such as a [separate test app](https://platform.claude.com/docs/en/manage-claude/oauth-apps/linked-billing/set-up-your-app#if-you-run-several-apps), isn’t linked to this one. Until the customer [links through this app](https://platform.claude.com/docs/en/manage-claude/oauth-apps/linked-billing/link-and-bill-a-customer#send-them-to-approve), a request can bill only you, with `bill_to: "self"`.

3. **The connection has ended.** The connection status reads `disconnected`, and the profile shows as **Unlinked** on your [User profiles page](https://platform.claude.com/customers/user-profiles). The status’s `last_revoked_reason.type` says why. Until the customer [links again](https://platform.claude.com/docs/en/manage-claude/oauth-apps/linked-billing/manage-customers#link-a-customer-again), a request can bill only you, with `bill_to: "self"`.

4. **The connection status reads `connected`, and the request is still refused.**

   * **A new connection:** It usually works at once, but it can take about 10 seconds after the code exchange. If the connection is that new, wait until about 10 seconds have passed since the exchange, and then send the request once more.
   * **An earlier connection’s access token:** A customer’s access token works only for the connection that issued it. After that connection ends, a request with its token can get this error or a [`401 authentication_error`](https://platform.claude.com/docs/en/manage-claude/oauth-apps/linked-billing/errors#authentication-error), even if the customer has linked again. Use the new connection’s access token.
   * **Neither:** Send a refused request’s ID to [Anthropic support](https://support.claude.com/en/articles/9015913-how-to-get-support) or to your Anthropic account team if you have one.
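
The four causes can be sketched as one ordered check. It assumes that you’ve already checked your request and read the connection status, and that any status other than `not_connected` or `disconnected` is `connected`. The function name, its parameters, and the action labels are hypothetical.

```python
NEW_CONNECTION_DELAY_S = 10.0  # A new connection can take about 10 seconds.


def triage_not_authorized(request_is_correct: bool, connection_status: str,
                          seconds_since_exchange: float,
                          token_from_earlier_connection: bool):
    """Hypothetical helper: return (action, seconds to wait first)."""
    if not request_is_correct:  # Cause 1
        return "correct_request", 0.0
    if connection_status == "not_connected":  # Cause 2
        return "send_to_approve", 0.0
    if connection_status == "disconnected":  # Cause 3
        return "link_again", 0.0

    # Cause 4. Assumption: the only remaining status is "connected".
    if seconds_since_exchange < NEW_CONNECTION_DELAY_S:
        return "retry_once", NEW_CONNECTION_DELAY_S - seconds_since_exchange
    if token_from_earlier_connection:
        return "use_new_connection_token", 0.0
    return "contact_support", 0.0
```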

### 403 `user_profile_not_billable`

Find the cause before you ask the customer to link again, because linking the same organization again can fix only cause 2.

Check these causes in order:

1. **Your request’s credential.** The request must authenticate as your app’s [operator service account](https://platform.claude.com/docs/en/manage-claude/oauth-apps/linked-billing/set-up-your-app#service-account) or with a customer’s access token. Any other credential is refused, such as an API key that isn’t bound to a service account. So is a service account that operates no OAuth app, such as an [operator that you replaced](https://platform.claude.com/docs/en/manage-claude/oauth-apps/linked-billing/set-up-your-app#if-you-change-the-service-account). Correct the request.

2. **Operator-only authentication.** If you [turned off operator-only authentication](https://platform.claude.com/docs/en/manage-claude/oauth-apps/linked-billing/credential-for-each-customer#turn-off-operator-only-authentication), only a customer’s own access token can bill them. A request from your service account alone is refused, even though the customer shows as **Linked**.

   * **You hold the customer’s access token:** Send the request with it. If it has expired, [refresh the OAuth tokens](https://platform.claude.com/docs/en/manage-claude/oauth-apps/linked-billing/credential-for-each-customer#refresh-the-tokens) first.
   * **You hold no refresh token, or the refresh returns `invalid_grant`:** [Link the customer again](https://platform.claude.com/docs/en/manage-claude/oauth-apps/linked-billing/manage-customers#link-a-customer-again).

3. **The customer’s organization.** You can’t see its status from your side, so ask the customer how their organization pays for its Claude API usage.

   * **It isn’t eligible:** It must [pay Anthropic directly](https://platform.claude.com/docs/en/manage-claude/oauth-apps/linked-billing#eligible-customers). Some organizations billed through a cloud marketplace can link, and then every request that you bill to them gets this error.
   * **It has no billing set up:** A new organization can link before it has billing set up. Until billing is set up, requests that you bill to it get this error, not the out-of-credit `402`. Ask the customer to buy credits on their [Billing page](https://platform.claude.com/spending/billing), and then send the request again. A purchase can take some time to apply, so if you still get this error or [`linked_organization_spend_limit_reached`](https://platform.claude.com/docs/en/manage-claude/oauth-apps/linked-billing/errors#linked-organization-spend-limit-reached), try again later.

4. **Something only Anthropic can see.** The customer shows as **Linked**, and your request is correct. Send a refused request’s ID to [Anthropic support](https://support.claude.com/en/articles/9015913-how-to-get-support) or to your Anthropic account team if you have one.
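
You can check causes 1 and 2 from your own records, as in this minimal sketch. The function name, the `credential` values, and the action labels are hypothetical. Causes 3 and 4 need the customer or Anthropic, so the sketch hands them off.

```python
def triage_not_billable(credential: str, operator_only_auth_on: bool,
                        has_valid_access_token: bool,
                        has_usable_refresh_token: bool) -> str:
    """Hypothetical helper. credential is "operator", "customer_token", or "other"."""
    # Cause 1: any other credential is refused.
    if credential not in ("operator", "customer_token"):
        return "correct_credential"

    # Cause 2: with operator-only authentication off, the customer's token is needed.
    if credential == "operator" and not operator_only_auth_on:
        if has_valid_access_token:
            return "send_with_customer_token"
        # Assumption: a refresh token that got invalid_grant counts as unusable.
        if has_usable_refresh_token:
            return "refresh_tokens"
        return "link_again"

    # Causes 3 and 4 aren't visible from your side.
    return "ask_customer_then_support"
```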

### 403 `linked_billing_required`

Send the request [as one that your customer pays for](https://platform.claude.com/docs/en/manage-claude/oauth-apps/linked-billing/link-and-bill-a-customer#your-customer-pays).

Anthropic has [limited your organization to billing customers](https://platform.claude.com/docs/en/manage-claude/oauth-apps/linked-billing#limited-to-billing-customers), so you can’t pay for requests yourself.

Check these causes in order:

1. **The request doesn’t bill a customer.** It neither sets `bill_to: "user_profile"` in `billing_policy` nor uses a [customer’s access token](https://platform.claude.com/docs/en/manage-claude/oauth-apps/linked-billing/credential-for-each-customer#call-claude-with-a-token).
2. **The user profile is linked to the organization that owns your app.** That link works only while the app’s status is **Testing**. Bill a customer’s profile instead.
3. **The user profile’s `access_type` isn’t `passthrough`.** Update the profile with `"access_type": "passthrough"`. The change can take about 10 minutes to apply.

Where this page says to send a request billed to you, that fix doesn’t work for your organization.
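
A sketch that returns the first of the three causes that fits, assuming that you track these facts yourself. The function name and its parameters are hypothetical.

```python
from typing import Optional


def linked_billing_cause(bill_to: Optional[str], uses_customer_token: bool,
                         linked_to_own_org: bool, app_status: str,
                         access_type: str) -> Optional[int]:
    """Hypothetical helper: return cause 1, 2, or 3, or None if none fits."""
    if bill_to != "user_profile" and not uses_customer_token:
        return 1  # The request doesn't bill a customer.
    # Assumption: app_status is the label that the Console shows.
    if linked_to_own_org and app_status != "Testing":
        return 2  # A link to your own organization works only while testing.
    if access_type != "passthrough":
        return 3
    return None
```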

### 402 `linked_organization_spend_limit_reached`

Ask a person with the Admin or Billing role in the customer’s organization to check these limits in the Claude Console. The response doesn’t say which one applies:

* **Their spend cap for your app:** On the page for your app under [Linked platforms](https://platform.claude.com/keys/linked-platforms), they can set or raise it. A cap set there replaces the default cap that they set for all linked platforms.
* **Their organization’s monthly spend limit:** Under [Spend limits](https://platform.claude.com/spending/spend-limits), they can raise it.
* **Their credit balance:** On their [Billing page](https://platform.claude.com/spending/billing), they can buy credits. A purchase can take some time to apply, so a request soon after it can still get this error. If so, try again later. Some credits can’t pay for these requests, so an organization with a balance above $0 USD can still get this error: see [Which credits can pay](https://platform.claude.com/docs/en/manage-claude/oauth-apps/linked-billing#which-credits-can-pay).

While your app isn’t live, a cap can’t go above $50 USD. A refusal at $50 USD then lasts until the next month begins (UTC): see [Caps while testing](https://platform.claude.com/docs/en/manage-claude/oauth-apps/linked-billing/test-and-publish#caps-while-testing).
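
To pause a test customer until then, you can compute the start of the next month in UTC. A minimal sketch, assuming that the refusal lifts at 00:00 UTC on the first day. The function name is hypothetical.

```python
from datetime import datetime, timezone


def next_month_start_utc(now: datetime) -> datetime:
    """Hypothetical helper. Pass a timezone-aware datetime."""
    now = now.astimezone(timezone.utc)  # The month boundary is in UTC.
    if now.month == 12:
        year, month = now.year + 1, 1
    else:
        year, month = now.year, now.month + 1
    # Assumption: the new month starts at 00:00 UTC on day 1.
    return datetime(year, month, 1, tzinfo=timezone.utc)
```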

An organization that has billing set up but no credit gets this code. One whose billing isn’t set up yet gets [`user_profile_not_billable`](https://platform.claude.com/docs/en/manage-claude/oauth-apps/linked-billing/errors#user-profile-not-billable).

### 402 `linked_organization_billing_unavailable`

What to do depends on when the error arrives:

* **Before a reply starts:** Anthropic can’t bill the customer’s organization, for example because it’s suspended. The response doesn’t say why. Ask the customer to check their Claude account and their billing status with Anthropic.
* **After Claude has started a reply:** Usually, the organization’s credit ran out, though a suspension can also cut off a reply. Ask the customer to buy credits on their [Billing page](https://platform.claude.com/spending/billing) or to check their account.

A request that isn’t streamed gets an HTTP `402` in both cases, so follow both. A customer who has no credit when the request arrives gets [`linked_organization_spend_limit_reached`](https://platform.claude.com/docs/en/manage-claude/oauth-apps/linked-billing/errors#linked-organization-spend-limit-reached) instead.

On a streamed reply, the HTTP status is already `200` when the reply is cut off, so the error arrives in the stream:

* **On `/v1/messages`:** As an `error` event whose `error.type` is `billing_error` and whose `error.details.error_code` is this code. The SDK’s class for a `402` doesn’t catch it.
* **On `/v1/chat/completions`:** As a last `data:` line that holds an OpenAI error object, with `billing_error` in `error.code` and no `[DONE]` after it.

No one pays for the reply that was cut off. If the request had already finished a step, such as Claude’s turn before a web search, the customer pays for that step.
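
If you read the stream yourself, a check for both stream forms might look like this sketch. It assumes that each event’s JSON fits on one `data:` line. The function name is hypothetical.

```python
import json
from typing import Iterable

CODE = "linked_organization_billing_unavailable"


def stream_cut_for_billing(lines: Iterable[str]) -> bool:
    """Hypothetical helper: return True if the stream carries this billing error."""
    for line in lines:
        if not line.startswith("data:"):
            continue  # Skip event names, comments, and blank lines.
        data = line[len("data:"):].strip()
        if data == "[DONE]":
            return False  # /v1/chat/completions finished normally.
        if not data:
            continue
        # Assumption: each data line holds one complete JSON object.
        error = json.loads(data).get("error")
        if not isinstance(error, dict):
            continue
        messages_form = (error.get("details") or {}).get("error_code") == CODE
        chat_form = error.get("code") == "billing_error"
        if messages_form or chat_form:
            return True
    return False
```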

### 400 `user_profile_required`

Send the customer’s user profile ID in the `anthropic-user-profile-id` header. The request set `bill_to: "user_profile"` without it. A request with a [customer’s access token](https://platform.claude.com/docs/en/manage-claude/oauth-apps/linked-billing/credential-for-each-customer#call-claude-with-a-token) doesn’t need the header.
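
You can catch this before sending by building the header in one place. A minimal sketch, with a hypothetical function name and parameters:

```python
from typing import Optional


def profile_header(bill_to: Optional[str], profile_id: Optional[str],
                   uses_customer_token: bool) -> dict:
    """Hypothetical helper: return the user profile header to send, if any."""
    if uses_customer_token:
        return {}  # A customer's access token doesn't need the header.
    if bill_to == "user_profile" and not profile_id:
        raise ValueError("bill_to user_profile needs a user profile ID")
    if profile_id:
        return {"anthropic-user-profile-id": profile_id}
    return {}
```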

### 401 `authentication_error`

Send the request again with the customer’s newest access token, or [refresh the OAuth tokens](https://platform.claude.com/docs/en/manage-claude/oauth-apps/linked-billing/credential-for-each-customer#refresh-the-tokens). [Link the customer again](https://platform.claude.com/docs/en/manage-claude/oauth-apps/linked-billing/manage-customers#link-a-customer-again) only if their profile shows as **Unlinked**, you hold no refresh token for them, or the refresh returns `invalid_grant`.

This entry covers requests with a customer’s access token that no longer works: it expired, a refresh replaced it, or it was revoked. A refresh also revokes the earlier token, so “revoked” in `error.message` doesn’t by itself mean that the connection ended. After a connection ends, each request with its token can get this error or a [`403 user_profile_billing_not_authorized`](https://platform.claude.com/docs/en/manage-claude/oauth-apps/linked-billing/errors#user-profile-billing-not-authorized), in no fixed order.
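
A sketch of this recovery order. It assumes a hypothetical `refresh` function that returns the token endpoint’s parsed JSON, with the standard OAuth `access_token` or `error` field, and that is `None` when you hold no refresh token. The action labels are also hypothetical.

```python
from typing import Callable, Optional


def recover_from_401(failed_token: str, newest_token: str, profile_unlinked: bool,
                     refresh: Optional[Callable[[], dict]]):
    """Hypothetical helper: return (action, access token to retry with or None)."""
    if profile_unlinked:
        return "link_again", None
    # Another refresh might already have replaced the token that failed.
    if newest_token != failed_token:
        return "retry", newest_token
    if refresh is None:
        return "link_again", None  # No refresh token for this customer.

    # Assumption: the response uses the standard OAuth field names.
    result = refresh()
    if result.get("error") == "invalid_grant":
        return "link_again", None
    if "access_token" in result:
        return "retry", result["access_token"]
    return "handle_failed_refresh", None
```

Checking for a newer token first avoids a refresh that would revoke a token that still works.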

### 429 `enforced_spend_limit_reached`

[Request a higher monthly spend cap](https://platform.claude.com/docs/en/api/rate-limits#requesting-higher-limits) for your organization, or wait until the next month begins (UTC). Sending the request again doesn’t help, even as one that you pay for.

Your organization reached your usage tier’s monthly spend cap. The customer’s spend cap for your app isn’t the cause, so the customer can’t fix it. See [Reaching your spend cap](https://platform.claude.com/docs/en/api/rate-limits#reaching-your-spend-cap).
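
If your client retries every `429`, exclude this one. A minimal sketch for `/v1/messages`, assuming that other `429` responses are rate limits that clear with time. The function name is hypothetical.

```python
def should_retry_429(body: dict) -> bool:
    """Hypothetical helper for a 429 response body from /v1/messages."""
    details = (body.get("error") or {}).get("details") or {}
    if details.get("error_code") == "enforced_spend_limit_reached":
        return False  # Lasts until the cap is raised or the next month begins.
    # Assumption: any other 429 is a rate limit that clears with time.
    return True
```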

### 503 `overloaded_error`

Retry with backoff. If the response has a `retry-after` header, wait at least that long. The Claude API couldn’t confirm whether it can bill the customer, so it didn’t serve or bill the request. A request that doesn’t bill a customer also gets this error if the Claude API can’t read your organization’s billing settings.
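
One common choice is exponential backoff with full jitter, with `retry-after` as the minimum wait. This sketch assumes that `retry-after` holds a number of seconds. The base delay, the cap, and the function name are hypothetical.

```python
import random
from typing import Callable, Optional


def retry_delay_s(attempt: int, retry_after: Optional[str],
                  base_s: float = 1.0, cap_s: float = 30.0,
                  rng: Callable[[], float] = random.random) -> float:
    """Hypothetical helper: seconds to wait before retry number attempt (from 0)."""
    # Full jitter: a random delay between 0 and the capped exponential step.
    backoff = rng() * min(cap_s, base_s * 2 ** attempt)
    if retry_after is None:
        return backoff
    try:
        minimum = float(retry_after)  # Assumption: the value is in seconds.
    except ValueError:
        minimum = cap_s  # Unreadable value: wait the full cap.
    return max(backoff, minimum)
```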

### Other errors with no code

| Status and type | Cause | Fix |
| ----- | ----- | ----- |
| `400 invalid_request_error` | The `anthropic-user-profile-id` header holds an ID that is malformed or isn’t one of your organization’s user profiles | Send the customer’s user profile ID |
| `400 invalid_request_error` | The request sends `billing_policy` without the `user-profiles-billing-2026-10-01` beta header | Add the beta header |
| `400 invalid_request_error` | `billing_policy` has a missing or invalid field | Correct `billing_policy` |
| `400 invalid_request_error` | The request bills a customer and uses [billable code execution features](https://platform.claude.com/docs/en/about-claude/pricing#code-execution-tool) | Send it as your operator service account, billed to you |
| `invalid_request_error` in an `errored` batch result | A request in a batch bills a customer: see [If you use Message Batches](https://platform.claude.com/docs/en/manage-claude/oauth-apps/linked-billing#if-you-use-message-batches) | Send it billed to you |
| `400 invalid_request_error` | The request uses a customer’s access token and sets `bill_to: "self"` | Send requests that you pay for as your operator service account |
| `400 invalid_request_error` | The request uses a customer’s access token and names another user profile | Name only that customer’s profile |
| `403 permission_error` | The request uses a customer’s access token on an endpoint that doesn’t take it, such as [Message Batches](https://platform.claude.com/docs/en/build-with-claude/batch-processing) | Send it as your operator service account |
| `403 permission_error` | Anthropic doesn’t bill your organization directly, so Anthropic can’t bill customers on your behalf | Bill customers from an organization that pays Anthropic directly |

An organization that Anthropic has [limited to billing customers](https://platform.claude.com/docs/en/manage-claude/oauth-apps/linked-billing#limited-to-billing-customers) can’t use Message Batches. Creating a batch returns a `403 permission_error` with no error code.
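
Several causes in the table depend only on what you send, so you can check for them first. This sketch covers five of them. It assumes lowercase header names. `billing_policy` is a top-level field of a Messages request body, and in a batch it's in each request's `params`, so pass those as `body`. Beta names go in a comma-separated `anthropic-beta` header. The function name, its parameters, and the messages are hypothetical.

```python
from typing import List, Optional

BETA = "user-profiles-billing-2026-10-01"


def preflight(headers: dict, body: dict, token_profile_id: Optional[str] = None,
              is_batch: bool = False) -> List[str]:
    """Hypothetical helper. token_profile_id is set only for a customer's access token."""
    problems = []
    # billing_policy is a top-level field of a Messages request body.
    # For a batch, pass each request's params as body.
    policy = body.get("billing_policy")
    bill_to = (policy or {}).get("bill_to")
    betas = [b.strip() for b in headers.get("anthropic-beta", "").split(",")]
    named_profile = headers.get("anthropic-user-profile-id")

    if policy is not None and BETA not in betas:
        problems.append("missing beta header")
    if token_profile_id is not None:
        if bill_to == "self":
            problems.append("customer token with bill_to self")
        if named_profile is not None and named_profile != token_profile_id:
            problems.append("customer token names another profile")
        if is_batch:
            problems.append("customer token on Message Batches")
    if is_batch and bill_to == "user_profile":
        problems.append("batch request bills a customer")
    return problems
```

An empty list doesn’t guarantee that the request succeeds: the sketch doesn’t check the other causes.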