---
title: Manage linked customers
url: https://platform.claude.com/docs/en/manage-claude/oauth-apps/linked-billing/manage-customers
description: "Check and manage linked customers: see their usage, unlink them or link them again, and move them to another organization or off their API key."
---

<Warning>
  Claude Platform OAuth is a Beta Service: prerelease software provided under your agreement with Anthropic, such as the [Commercial Terms of Service](https://www.anthropic.com/legal/commercial-terms), and the [Service Specific Terms](https://www.anthropic.com/legal/service-specific-terms). Endpoints, parameters, and behavior can change during the beta. It might not be suitable for production use.
</Warning>

After customers link, you manage them from the Claude Console and from your back end. Each customer has a [user profile](https://platform.claude.com/docs/en/manage-claude/user-profiles) in your organization, which you created to link them. Linking creates a connection, the record that ties the customer’s Claude organization to that profile.

## Before you begin

* **The customer’s IDs:** the user profile ID (`uprof_…`) and the `connection_id` (`ocon_…`) that you stored when you [linked the customer](https://platform.claude.com/docs/en/manage-claude/oauth-apps/linked-billing/link-and-bill-a-customer#save-the-connection-and-its-tokens).
* **To check a customer’s status or use the unlink endpoint:** your app’s [operator service account](https://platform.claude.com/docs/en/manage-claude/oauth-apps/linked-billing/set-up-your-app#service-account) with an access token from [Workload Identity Federation](https://platform.claude.com/docs/en/manage-claude/workload-identity-federation). The token must come from a federation rule with the `workspace:developer` scope, which is the default.
* **To unlink through `auth.claude.com`:** your app’s [client authentication](https://platform.claude.com/docs/en/manage-claude/oauth-apps/linked-billing/set-up-your-app#set-up-client-authentication). The client assertion is a JWT for your app’s **Expected audience**. The samples read it from the file that the `CLIENT_ASSERTION_FILE` environment variable names, except the cURL sample, where you paste it in place of `YOUR_CLIENT_ASSERTION_JWT`.
* **To read usage from your back end:** an [Admin API credential](https://platform.claude.com/docs/en/manage-claude/oauth-apps/linked-billing/manage-customers#if-you-read-usage-from-your-back-end).

## View customers and usage

Open the [User profiles](https://platform.claude.com/customers/user-profiles) page in the Console. Your app’s **Overview** tab also lists its linked customers. For each user profile, the User profiles page lists **Requests**, **Tokens**, and **Your spend** over the last 28 days. Click a profile to see its usage over the last 7, 28, or 90 days.

* A profile with an active connection reads **Linked**, one whose connection has ended reads **Unlinked**, and one that was never linked reads **Not linked**. Only members with the Admin role see these statuses and the **Unlink** action.
* **Your spend** is your own cost for the profile’s requests, before Anthropic applies any credits.
* A request that the customer pays for adds to **Requests** and **Tokens** and adds nothing to **Your spend**.
* The page doesn’t display what the customer paid or the customer’s rates.

The figures refresh about once an hour, and a request can take a few hours to appear.

Because the figures lag behind actual usage, don’t use them to stop a customer’s usage at an amount that you choose. The customer’s own [spend caps](https://platform.claude.com/docs/en/manage-claude/oauth-apps/linked-billing/what-your-customers-see#spend-caps) do that.

## Check whether a customer is linked

From your back end, call `GET /v1/user_profiles/{id}` with the customer’s user profile ID. Send your app’s client ID in `oauth_app_id`, and send the `user-profiles-search-2026-08-30` beta header. Authenticate as your operator service account. The SDK doesn’t send `oauth_app_id`, so the sample calls the endpoint over HTTP.

In this sample, `ANTHROPIC_AUTH_TOKEN` holds the service account’s access token, which you [get from your workload](https://platform.claude.com/docs/en/manage-claude/workload-identity-federation#authenticate-from-your-workload). Set the variable only where you run cURL. If it’s set where the SDK or CLI runs, they use it in place of federation.

<CodeGroup exclude="shell:CLI, python, typescript, csharp, go, java, php, ruby">
  ```bash cURL
  curl "https://api.anthropic.com/v1/user_profiles/uprof_01HV9Z?oauth_app_id=clid_01ABcDeFgHiJkLmNoPqRsTuV" \
    -H "authorization: Bearer $ANTHROPIC_AUTH_TOKEN" \
    -H "anthropic-version: 2026-10-21" \
    -H "anthropic-beta: user-profiles-search-2026-08-30"
  ```
</CodeGroup>

In the response, `connection_status.type` describes the profile’s connection to your app:

| `connection_status.type` | In the Console | Meaning |
| ----- | ----- | ----- |
| `connected` | **Linked** | A connection to your app is active |
| `disconnected` | **Unlinked** | The profile was linked, and its connections have ended |
| `not_connected` | **Not linked** | The profile has never been linked to your app |

A `connected` status doesn’t guarantee that a request bills the customer. On every request that bills a customer, handle the `403` codes and the two `402` [billing errors](https://platform.claude.com/docs/en/manage-claude/oauth-apps/linked-billing/errors#while-billing).

For a `disconnected` profile, these fields say when and why the last connection ended. The reasons in the table are examples, not a complete list:

| Field | What it says |
| ----- | ----- |
| `last_revoked_at` | When the last connection ended |
| `last_revoked_reason.type` | Why the last connection ended. `revoked_by_admin`: a member of the customer’s organization with the Admin or Billing role unlinked your app. `revoked_by_app_owner`: your organization or your back end unlinked the customer. |

For any status, `oauth_connections.data` lists up to 100 of the profile’s connections to your app. `truncated` is set when the list might be incomplete.
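As a minimal sketch of the same check from application code, this example builds the request with Python’s standard library and reads the status and the connection list described in this section. The function names are hypothetical.

```python
import json
import urllib.parse
import urllib.request


def build_status_request(profile_id: str, client_id: str, token: str) -> urllib.request.Request:
    """Build the same GET request as the cURL sample (hypothetical helper)."""
    path = urllib.parse.quote(profile_id, safe="")
    query = urllib.parse.urlencode({"oauth_app_id": client_id})
    return urllib.request.Request(
        f"https://api.anthropic.com/v1/user_profiles/{path}?{query}",
        headers={
            "authorization": f"Bearer {token}",
            "anthropic-version": "2026-10-21",
            "anthropic-beta": "user-profiles-search-2026-08-30",
        },
    )


def fetch_profile(request: urllib.request.Request) -> dict:
    """Send the request. urlopen raises HTTPError for 4xx and 5xx responses."""
    with urllib.request.urlopen(request, timeout=10) as response:
        return json.load(response)


def summarize(profile: dict) -> dict:
    """Pick out the status and the connection list from the response body."""
    status = profile.get("connection_status") or {}
    connections = profile.get("oauth_connections") or {}
    return {
        "status": status.get("type"),
        "connection_count": len(connections.get("data") or []),
    }
```

The token is a function argument, so the process doesn’t need `ANTHROPIC_AUTH_TOKEN` in its environment.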

## Unlink a customer

<Warning>
  Unlinking stops new requests that bill the customer until the customer approves again and you exchange the code from that approval.
</Warning>

In the Console, you can unlink a customer in two places:

* **Your app’s Overview tab:** Under **Linked customers**, **Unlink** in the customer’s row menu ends their connection to that app only.
* **The User profiles page:** **Unlink** is in a profile’s row menu and at the top right of its page. It ends the profile’s connections to all of your apps, test apps included.

From your back end, send a revocation request to `auth.claude.com` with your app’s client authentication and one of these:

* **`connection_id`:** Ends that one connection. Use it when you have it.
* **`user_profile_id`:** Sent in place of `connection_id`, it ends every connection of your app on that profile. That includes one the customer made after you stored your IDs.

<CodeGroup exclude="shell:CLI">
  ```bash cURL
  curl https://auth.claude.com/v1/oauth/revoke \
    -H "content-type: application/json" \
    -d @- <<'JSON'
  {
    "connection_id": "ocon_01HV9Z",
    "client_id": "clid_01ABcDeFgHiJkLmNoPqRsTuV",
    "client_assertion_type": "urn:ietf:params:oauth:client-assertion-type:jwt-bearer",
    "client_assertion": "YOUR_CLIENT_ASSERTION_JWT"
  }
  JSON
  ```

  <CodeGroupItem language="CLI">
    The `ant` CLI has no command for `auth.claude.com`. Send the request with cURL or in your application’s language.
  </CodeGroupItem>

  ```python Python
  import os
  from pathlib import Path

  import httpx2  # comes with the Anthropic SDK

  # The connection ID that you stored when you linked the customer
  connection_id = "ocon_01HV9Z"

  assertion_file = Path(os.environ["CLIENT_ASSERTION_FILE"])

  response = httpx2.post(
      "https://auth.claude.com/v1/oauth/revoke",
      json={
          "connection_id": connection_id,
          "client_id": "clid_01ABcDeFgHiJkLmNoPqRsTuV",
          "client_assertion_type": "urn:ietf:params:oauth:client-assertion-type:jwt-bearer",
          "client_assertion": assertion_file.read_text().strip(),
      },
      timeout=10,
  )
  if not response.is_success:
      raise RuntimeError(f"Revoke failed: {response.status_code} {response.text}")

  print(response.json()["revoked_connection_ids"])
  ```

  ```typescript TypeScript
  import { readFile } from "node:fs/promises";

  // The connection ID that you stored when you linked the customer
  const connectionId = "ocon_01HV9Z";

  const jwt = await readFile(process.env.CLIENT_ASSERTION_FILE!, "utf8");

  const response = await fetch("https://auth.claude.com/v1/oauth/revoke", {
    method: "POST",
    redirect: "error",
    signal: AbortSignal.timeout(10_000),
    headers: { "content-type": "application/json" },
    body: JSON.stringify({
      connection_id: connectionId,
      client_id: "clid_01ABcDeFgHiJkLmNoPqRsTuV",
      client_assertion_type: "urn:ietf:params:oauth:client-assertion-type:jwt-bearer",
      client_assertion: jwt.trim()
    })
  });
  if (!response.ok) {
    throw new Error(`Revoke failed: ${response.status} ${await response.text()}`);
  }

  const result = (await response.json()) as { revoked_connection_ids: string[] };
  console.log(result.revoked_connection_ids);
  ```

  ```csharp C#
  using System.Net.Http.Json;
  using System.Text.Json;

  // The connection ID that you stored when you linked the customer
  var connectionId = "ocon_01HV9Z";

  var assertionFile = Environment.GetEnvironmentVariable("CLIENT_ASSERTION_FILE")!;
  var jwt = await File.ReadAllTextAsync(assertionFile);

  using var http = new HttpClient { Timeout = TimeSpan.FromSeconds(10) };
  using var response = await http.PostAsJsonAsync(
      "https://auth.claude.com/v1/oauth/revoke",
      new Dictionary<string, string>
      {
          ["connection_id"] = connectionId,
          ["client_id"] = "clid_01ABcDeFgHiJkLmNoPqRsTuV",
          ["client_assertion_type"] = "urn:ietf:params:oauth:client-assertion-type:jwt-bearer",
          ["client_assertion"] = jwt.Trim(),
      }
  );
  if (!response.IsSuccessStatusCode)
  {
      var details = await response.Content.ReadAsStringAsync();
      throw new HttpRequestException($"Revoke failed: {(int)response.StatusCode} {details}");
  }

  var result = await response.Content.ReadFromJsonAsync<JsonElement>();
  Console.WriteLine(result.GetProperty("revoked_connection_ids"));
  ```

  ```go Go
  package main

  import (
  	"bytes"
  	"encoding/json"
  	"fmt"
  	"io"
  	"log"
  	"net/http"
  	"os"
  	"strings"
  	"time"
  )

  func main() {
  	// The connection ID that you stored when you linked the customer
  	connectionID := "ocon_01HV9Z"

  	jwt, err := os.ReadFile(os.Getenv("CLIENT_ASSERTION_FILE"))
  	if err != nil {
  		log.Fatal(err)
  	}

  	body, err := json.Marshal(map[string]string{
  		"connection_id":         connectionID,
  		"client_id":             "clid_01ABcDeFgHiJkLmNoPqRsTuV",
  		"client_assertion_type": "urn:ietf:params:oauth:client-assertion-type:jwt-bearer",
  		"client_assertion":      strings.TrimSpace(string(jwt)),
  	})
  	if err != nil {
  		log.Fatal(err)
  	}

  	httpClient := &http.Client{Timeout: 10 * time.Second}
  	endpoint := "https://auth.claude.com/v1/oauth/revoke"
  	response, err := httpClient.Post(endpoint, "application/json", bytes.NewReader(body))
  	if err != nil {
  		log.Fatal(err)
  	}
  	defer response.Body.Close()
  	if response.StatusCode/100 != 2 {
  		details, _ := io.ReadAll(response.Body)
  		log.Fatalf("revoke failed: %d %s", response.StatusCode, details)
  	}

  	var result struct {
  		RevokedConnectionIDs []string `json:"revoked_connection_ids"`
  	}
  	if err := json.NewDecoder(response.Body).Decode(&result); err != nil {
  		log.Fatal(err)
  	}
  	fmt.Println(result.RevokedConnectionIDs)
  }
  ```

  ```java Java
  // Module imports and compact source files need Java 25 or later
  import module java.base;
  import module java.net.http;
  import com.fasterxml.jackson.databind.ObjectMapper; // Jackson comes with the Anthropic SDK

  void main() throws Exception {
      // The connection ID that you stored when you linked the customer
      var connectionId = "ocon_01HV9Z";

      var jwt = Files.readString(Path.of(System.getenv("CLIENT_ASSERTION_FILE")));

      var mapper = new ObjectMapper();
      var body = mapper.createObjectNode()
          .put("connection_id", connectionId)
          .put("client_id", "clid_01ABcDeFgHiJkLmNoPqRsTuV")
          .put("client_assertion_type", "urn:ietf:params:oauth:client-assertion-type:jwt-bearer")
          .put("client_assertion", jwt.strip());

      var request = HttpRequest.newBuilder(URI.create("https://auth.claude.com/v1/oauth/revoke"))
          .header("content-type", "application/json")
          .timeout(Duration.ofSeconds(10))
          .POST(HttpRequest.BodyPublishers.ofString(body.toString()))
          .build();
      var response = HttpClient.newHttpClient().send(request, HttpResponse.BodyHandlers.ofString());
      if (response.statusCode() / 100 != 2) {
          throw new IOException("Revoke failed: " + response.statusCode() + " " + response.body());
      }

      IO.println(mapper.readTree(response.body()).get("revoked_connection_ids"));
  }
  ```

  ```php PHP
  <?php

  // The connection ID that you stored when you linked the customer
  $connectionId = 'ocon_01HV9Z';

  $jwt = file_get_contents((string) getenv('CLIENT_ASSERTION_FILE'))
      ?: throw new \RuntimeException('Cannot read the client assertion file');

  $body = json_encode([
      'connection_id' => $connectionId,
      'client_id' => 'clid_01ABcDeFgHiJkLmNoPqRsTuV',
      'client_assertion_type' => 'urn:ietf:params:oauth:client-assertion-type:jwt-bearer',
      'client_assertion' => trim($jwt),
  ], JSON_THROW_ON_ERROR);

  $context = stream_context_create(['http' => [
      'method' => 'POST',
      'header' => 'content-type: application/json',
      'content' => $body,
      'timeout' => 10,
      'ignore_errors' => true, // keep the body of an error response
  ]]);
  $response = file_get_contents('https://auth.claude.com/v1/oauth/revoke', context: $context);
  $status = http_get_last_response_headers()[0] ?? ''; // needs PHP 8.4 or later
  if ($response === false || !preg_match('{^HTTP/\S+ 2}', $status)) {
      throw new \RuntimeException("Revoke failed: {$status} {$response}");
  }

  /** @var array{revoked_connection_ids: list<string>} $result */
  $result = json_decode($response, associative: true, flags: JSON_THROW_ON_ERROR);
  echo implode(', ', $result['revoked_connection_ids']), PHP_EOL;
  ```

  ```ruby Ruby
  require "json"
  require "net/http"

  # The connection ID that you stored when you linked the customer
  connection_id = "ocon_01HV9Z"

  jwt = File.read(ENV.fetch("CLIENT_ASSERTION_FILE"))

  body = {
    connection_id:,
    client_id: "clid_01ABcDeFgHiJkLmNoPqRsTuV",
    client_assertion_type: "urn:ietf:params:oauth:client-assertion-type:jwt-bearer",
    client_assertion: jwt.strip
  }
  response = Net::HTTP.start("auth.claude.com", 443, use_ssl: true, read_timeout: 10) do |http|
    http.post("/v1/oauth/revoke", body.to_json, "content-type" => "application/json")
  end
  raise "Revoke failed: #{response.code} #{response.body}" unless response.is_a?(Net::HTTPSuccess)

  puts(JSON.parse(response.body).fetch("revoked_connection_ids"))
  ```

  ```rust Rust
  // cargo add anyhow serde_json
  // cargo add reqwest --features json
  // cargo add tokio --features fs,macros,rt-multi-thread
  use std::{env, time::Duration};

  use anyhow::ensure;
  use serde_json::{Value, json};
  use tokio::fs;

  #[tokio::main]
  async fn main() -> anyhow::Result<()> {
      // The connection ID that you stored when you linked the customer
      let connection_id = "ocon_01HV9Z";

      let assertion = fs::read_to_string(env::var("CLIENT_ASSERTION_FILE")?).await?;

      let request = json!({
          "connection_id": connection_id,
          "client_id": "clid_01ABcDeFgHiJkLmNoPqRsTuV",
          "client_assertion_type": "urn:ietf:params:oauth:client-assertion-type:jwt-bearer",
          "client_assertion": assertion.trim(),
      });
      let http = reqwest::Client::builder()
          .redirect(reqwest::redirect::Policy::none())
          .build()?;
      let response = http
          .post("https://auth.claude.com/v1/oauth/revoke")
          .json(&request)
          .timeout(Duration::from_secs(10))
          .send()
          .await?;
      let status = response.status();
      ensure!(
          status.is_success(),
          "Revoke failed: {status} {}",
          response.text().await?
      );

      let body: Value = response.json().await?;
      let revoked = &body["revoked_connection_ids"];
      println!("{revoked}");
      Ok(())
  }
  ```
</CodeGroup>

The response’s `revoked_connection_ids` lists the connections that the request ended. An empty list means that it found none to end: usually the connection had already ended, or the ID was unknown. Because an ended connection only yields an empty list, you can safely repeat a request that sends `connection_id`. To confirm the result, [check whether the customer is linked](https://platform.claude.com/docs/en/manage-claude/oauth-apps/linked-billing/manage-customers#check-a-links-status). To unlink through the Claude API instead, see [If you unlink through the Claude API](https://platform.claude.com/docs/en/manage-claude/oauth-apps/linked-billing/manage-customers#if-you-unlink-through-the-claude-api).
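The samples send `connection_id`. If your back end also unlinks by profile, one option is to build both request bodies in one place. This is a minimal sketch with a hypothetical `build_revoke_body` helper, and the field names come from the samples.

```python
from typing import Optional

ASSERTION_TYPE = "urn:ietf:params:oauth:client-assertion-type:jwt-bearer"


def build_revoke_body(
    client_id: str,
    client_assertion: str,
    *,
    connection_id: Optional[str] = None,
    user_profile_id: Optional[str] = None,
) -> dict:
    """Return the JSON body for a revocation request (hypothetical helper)."""
    # The request takes one of the two IDs, so reject both and neither
    if bool(connection_id) == bool(user_profile_id):
        raise ValueError("Pass exactly one of connection_id or user_profile_id")

    if connection_id:
        target = {"connection_id": connection_id}  # ends that one connection
    else:
        target = {"user_profile_id": user_profile_id}  # ends all of the app's connections

    return {
        **target,
        "client_id": client_id,
        "client_assertion_type": ASSERTION_TYPE,
        "client_assertion": client_assertion.strip(),
    }
```

The helper raises an error when no ID is given and doesn’t fall back to `user_profile_id`, because that ID can also end a connection that the customer made later.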

After you unlink, these things happen:

* The profile shows as **Unlinked**. Unlinking doesn’t delete it.
* The connection’s OAuth tokens stop working, so you can delete them from your secret store.
* New requests that bill the customer typically stop within about 10 seconds, whoever unlinked. Requests that are already running finish and are billed to the customer.
* A request that bills the customer gets [`403 user_profile_billing_not_authorized`](https://platform.claude.com/docs/en/manage-claude/oauth-apps/linked-billing/errors#user-profile-billing-not-authorized). One sent with the customer’s access token can get a [`401 authentication_error`](https://platform.claude.com/docs/en/manage-claude/oauth-apps/linked-billing/errors#authentication-error) instead.
* Anthropic emails the customer’s Admin and Billing members when you unlink from your back end by either route. It doesn’t email them when you unlink in the Console. See [which emails your customers get](https://platform.claude.com/docs/en/manage-claude/oauth-apps/linked-billing/what-your-customers-see#emails).

You can still serve the customer at your own cost with [`bill_to: "self"`](https://platform.claude.com/docs/en/manage-claude/oauth-apps/linked-billing/link-and-bill-a-customer#you-pay). Tell the customer yourself whenever you unlink them, because Anthropic doesn’t guarantee that an email is sent or delivered.
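One way to react to these refusals is to confirm the unlink before you change who pays. This sketch assumes that you have already read the HTTP status and the error code from the response. The function, the `check_status` callback, and the returned step names are hypothetical.

```python
from typing import Callable


def next_step(
    status: int,
    error_code: str,
    used_customer_token: bool,
    check_status: Callable[[], str],  # hypothetical: returns connection_status.type
    serve_at_own_cost: bool,
) -> str:
    """Choose what to do after a request that bills the customer is refused."""
    not_authorized = status == 403 and error_code == "user_profile_billing_not_authorized"
    token_rejected = used_customer_token and status == 401 and error_code == "authentication_error"
    if not (not_authorized or token_rejected):
        return "handle_as_other_error"

    # Confirm that the connection ended instead of inferring it from the error
    if check_status() != "disconnected":
        return "handle_as_other_error"

    return "retry_with_bill_to_self" if serve_at_own_cost else "ask_customer_to_link_again"
```

`serve_at_own_cost` is an explicit argument because `bill_to: "self"` moves the cost to you.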

## Link a customer again

If the customer’s connection has ended (**Unlinked**), [send them to approve](https://platform.claude.com/docs/en/manage-claude/oauth-apps/linked-billing/link-and-bill-a-customer#send-them-to-approve) again with their existing user profile. There’s nothing to unlink, and a new profile would split their usage history.

While the connection is active, what you do depends on whether it has a refresh token. It has one if the customer approved `offline_access`:

* **The connection has no refresh token:** Don’t unlink. Send them to approve again with the same `scope`, which [gives you a new access token](https://platform.claude.com/docs/en/manage-claude/oauth-apps/linked-billing/link-and-bill-a-customer#if-a-customer-approves-again). If an access token leaked, [unlink the customer](https://platform.claude.com/docs/en/manage-claude/oauth-apps/linked-billing/manage-customers#unlink-a-customer) first, because approving again doesn’t revoke it.
* **The connection has a refresh token, even one that you lost:** Unlink the customer, then have them approve again, as the following steps describe.

When a customer’s connection has a refresh token, link the customer again in these cases:

* A refresh returned `invalid_grant`, or a failed refresh made you stop refreshing the customer’s tokens. First, [rule out a suspension and a cause on your side](https://platform.claude.com/docs/en/manage-claude/oauth-apps/linked-billing/credential-for-each-customer#if-a-refresh-fails).
* You lost a refresh token, a refresh token leaked, or you lost the code exchange’s response.
* The refresh token is close to its 1-year expiry.
* You changed the operator service account, and you use this customer’s OAuth tokens.

Billing through the connection stops from the unlink until your new code exchange succeeds. First, agree on a time with a person who has the Admin or Billing role in the customer’s organization. Then:

1. If the profile shows as **Linked**, [unlink the customer](https://platform.claude.com/docs/en/manage-claude/oauth-apps/linked-billing/manage-customers#unlink-a-customer).
2. [Send the customer to approve](https://platform.claude.com/docs/en/manage-claude/oauth-apps/linked-billing/link-and-bill-a-customer#send-them-to-approve) again with their existing user profile and the same scope, which includes `offline_access`.
3. Store the new `connection_id` and the new OAuth tokens in place of the earlier ones. The profile then shows as **Linked** again.
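The rules in this section can be sketched as one function that returns the steps in order. The function, its parameters, and the step names are hypothetical. `status` is the `connection_status.type` value from a status check.

```python
def plan_relink(
    status: str,
    approved_offline_access: bool,
    access_token_leaked: bool = False,
) -> list:
    """List the steps to link a customer again (hypothetical helper)."""
    if status not in ("connected", "disconnected"):
        raise ValueError(f"Can't plan a relink for status {status!r}")

    steps = []
    if status == "connected":
        if approved_offline_access:
            # The connection has a refresh token, even if you lost it.
            # Billing stops at the unlink, so agree on a time first.
            steps += ["agree_on_time", "unlink"]
        elif access_token_leaked:
            # Approving again doesn't revoke the leaked token
            steps.append("unlink")

    # Reuse the existing user profile for the new approval
    steps += ["send_to_approve", "exchange_code", "store_connection_and_tokens"]
    return steps
```

The function keys on the scope that the customer approved, not on whether you still hold a refresh token, because a lost refresh token still requires the unlink.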

## Move a customer to another organization

To bill a customer through another of their Claude organizations, unlink them and link them again. Until you unlink, the approval page offers only the organization that’s already linked. From the unlink until you exchange the code from the other organization’s approval, requests that bill the customer are refused.

Start when a person with the Admin or Billing role in the other organization is ready to approve. Then:

1. Unless the customer has already unlinked your app on their [Linked platforms](https://platform.claude.com/keys/linked-platforms) page, [unlink the customer](https://platform.claude.com/docs/en/manage-claude/oauth-apps/linked-billing/manage-customers#unlink-a-customer).
2. [Send them to approve](https://platform.claude.com/docs/en/manage-claude/oauth-apps/linked-billing/link-and-bill-a-customer#send-them-to-approve) again with the same user profile and scope, and have the person approve for the other organization.
3. Store the new `connection_id` in place of the earlier one, and store the new OAuth tokens if you use them. The profile then shows as **Linked** again, through the other organization.

The first organization’s spend cap for your app doesn’t carry over. For the cap that applies to the other organization, see [Spend caps in What your customers see](https://platform.claude.com/docs/en/manage-claude/oauth-apps/linked-billing/what-your-customers-see#spend-caps).
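As a minimal sketch of the three steps, this example shows which stored values stay and which change. The `CustomerLink` record and the three callbacks are hypothetical stand-ins for your own storage and HTTP calls. In a real app, the approval happens in the person’s browser, so it spans more than one request.

```python
from dataclasses import dataclass, replace
from typing import Callable, Optional


@dataclass(frozen=True)
class CustomerLink:
    """Hypothetical record of what you store for one customer."""

    user_profile_id: str
    scope: str
    connection_id: str
    tokens: Optional[dict] = None  # only if you use the customer's OAuth tokens


def move_to_other_organization(
    link: CustomerLink,
    is_linked: Callable[[str], bool],
    unlink: Callable[[str], None],
    approve_and_exchange: Callable[[str, str], dict],
) -> CustomerLink:
    # Step 1: skip the unlink if the customer already unlinked your app
    if is_linked(link.user_profile_id):
        unlink(link.user_profile_id)

    # Step 2: approve again with the same user profile and scope.
    # Assumption: the callback returns "connection_id" and, optionally, "tokens".
    result = approve_and_exchange(link.user_profile_id, link.scope)

    # Step 3: replace the connection ID and tokens, and keep the rest
    return replace(link, connection_id=result["connection_id"], tokens=result.get("tokens"))
```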

## Move a customer from their API key to Linked billing

Before you move a customer off their own API key, weigh two costs:

* **You pay for what can’t bill a customer:** [Message Batches](https://platform.claude.com/docs/en/build-with-claude/batch-processing), Claude Managed Agents, and billable code execution. An organization that Anthropic has [limited to billing customers](https://platform.claude.com/docs/en/manage-claude/oauth-apps/linked-billing#limited-to-billing-customers) can’t use these features.
* **The requests run in your organization:** Your rate limits and data terms apply. The customer’s zero data retention, business associate agreement (BAA), customer-managed encryption keys (CMEK), and IP allowlist don’t. See [Whose terms and limits apply](https://platform.claude.com/docs/en/manage-claude/oauth-apps/linked-billing#whose-data-terms-and-rate-limits-apply).

To move a customer:

1. [Link the customer](https://platform.claude.com/docs/en/manage-claude/oauth-apps/linked-billing/link-and-bill-a-customer), and store their `connection_id`.
2. Send their requests as your operator service account instead of with their key, and set `bill_to: "user_profile"` in [`billing_policy`](https://platform.claude.com/docs/en/manage-claude/oauth-apps/linked-billing/link-and-bill-a-customer#bill-a-request).
3. Delete the stored API key, and tell the customer that you did.

Their requests then add to their profile’s **Requests** on your [User profiles](https://platform.claude.com/customers/user-profiles) page. They add nothing to **Your spend**.
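Because some features can’t bill a customer, your back end might choose the payer for each feature after the move. This is a minimal sketch: the function and the feature labels are hypothetical names for your own code, not API values. How you pay for a given feature depends on that feature’s API.

```python
# Hypothetical labels for the features that can't bill a customer
CANNOT_BILL_CUSTOMER = {"message_batches", "managed_agents", "billable_code_execution"}


def choose_payer(feature: str, limited_to_billing_customers: bool = False) -> str:
    """Return who pays for a linked customer's use of a feature."""
    if feature not in CANNOT_BILL_CUSTOMER:
        return "user_profile"  # the customer pays
    if limited_to_billing_customers:
        raise RuntimeError(f"Your organization can't use {feature}")
    return "self"  # you pay
```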

## Decide how often to check whether customers are linked

A customer can unlink your app at any time on their [Linked platforms](https://platform.claude.com/keys/linked-platforms) page, and Anthropic doesn’t notify you. Decide when your product finds out:

* **When a request is refused:** Find [the cause of the refusal](https://platform.claude.com/docs/en/manage-claude/oauth-apps/linked-billing/errors#while-billing), and [check whether the customer is still linked](https://platform.claude.com/docs/en/manage-claude/oauth-apps/linked-billing/manage-customers#check-a-links-status).
* **Before you bill:** Check when the customer starts something in your product that bills them.
* **On a schedule:** Check every customer, and keep your product’s view of who’s linked up to date.

Checking more often shows an unlink sooner, at the cost of more requests.
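A scheduled check might look like this minimal sketch, which compares each stored status with the current one. `find_changes`, `StatusCheckError`, and the `check_status` callback are hypothetical. The callback is assumed to return `connection_status.type`, or `None` when the status is `null`.

```python
from typing import Callable, Optional

KNOWN_STATUSES = {"connected", "disconnected", "not_connected"}


class StatusCheckError(Exception):
    """Hypothetical error that check_status raises when a request fails."""


def find_changes(stored: dict, check_status: Callable[[str], Optional[str]]) -> dict:
    """Map each changed user profile ID to a (previous, current) pair."""
    changes = {}
    for profile_id, previous in stored.items():
        try:
            current = check_status(profile_id)
        except StatusCheckError:
            continue  # keep the stored status and try again on the next run
        if current not in KNOWN_STATUSES:
            continue  # an unknown status isn't evidence of an unlink
        if current != previous:
            changes[profile_id] = (previous, current)
    return changes
```

One failed check doesn’t stop the run, so the remaining customers still get checked.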

## Technical details, rules, and special cases

The rest of this page covers the API details behind these tasks. It also covers special cases, such as a failed unlink.

### If you unlink through the Claude API

Instead of sending a revocation request, you can call the Claude API’s unlink endpoint: send your app’s client ID in `oauth_app_id` to `POST /v1/user_profiles/{id}/unlink`. It ends the same connections as a revocation request with `user_profile_id`.

| Detail | Revocation request | Unlink endpoint |
| ----- | ----- | ----- |
| Host | `auth.claude.com` | `api.anthropic.com` |
| Authentication | Your app’s client authentication | Your operator service account |
| Beta header | None | `user-profiles-search-2026-08-30` |
| What it ends | One connection or every connection of your app on a profile | Every connection of your app on a profile |

In this sample, `ANTHROPIC_AUTH_TOKEN` holds your operator service account’s access token, as in [Check whether a customer is linked](https://platform.claude.com/docs/en/manage-claude/oauth-apps/linked-billing/manage-customers#check-a-links-status).

<CodeGroup exclude="shell:CLI, python, typescript, csharp, go, java, php, ruby">
  ```bash cURL
  curl https://api.anthropic.com/v1/user_profiles/uprof_01HV9Z/unlink \
    -H "authorization: Bearer $ANTHROPIC_AUTH_TOKEN" \
    -H "anthropic-version: 2026-10-21" \
    -H "anthropic-beta: user-profiles-search-2026-08-30" \
    -H "content-type: application/json" \
    -d '{"oauth_app_id": "clid_01ABcDeFgHiJkLmNoPqRsTuV"}'
  ```
</CodeGroup>

The response has `revoked_connection_ids`, which is empty if no connection was active.

### If the unlink endpoint returns a 503

A `503` from the unlink endpoint means that it might have ended only some of the connections. Send a revocation request for each `connection_id` that you had stored before the failed request. This works at any time: it ends what’s left and doesn’t touch a connection that the customer made after the failure.

Repeating the unlink with backoff also works within a day of the first request, but it also ends any connection that the customer made in the meantime. After a day, a repeat can return a `200` with an empty list. That later repeat doesn’t revoke what’s left of the connections that the failed request ended, so those connections can keep OAuth tokens or billing access.
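This minimal sketch falls back to one revocation request for each stored ID. The function and both callbacks are hypothetical wrappers around your HTTP calls: `call_unlink_endpoint` is assumed to return the status code and `revoked_connection_ids`, and `revoke_connection` to return `revoked_connection_ids`.

```python
from typing import Callable, Iterable


def unlink_profile(
    profile_id: str,
    stored_connection_ids: Iterable[str],
    call_unlink_endpoint: Callable[[str], tuple],  # hypothetical wrapper
    revoke_connection: Callable[[str], list],  # hypothetical wrapper
) -> list:
    """Unlink a profile, and finish by connection ID after a 503."""
    # Copy the IDs first, so a connection stored later isn't revoked
    ids_before_request = list(stored_connection_ids)

    status, revoked = call_unlink_endpoint(profile_id)
    if status == 200:
        return revoked
    if status != 503:
        raise RuntimeError(f"Unlink failed: {status}")

    # A request by connection_id is safe to send for an ID that already ended
    ended = []
    for connection_id in ids_before_request:
        ended.extend(revoke_connection(connection_id))
    return ended
```

After the fallback, the returned list holds only what the revocation requests reported, so it might omit connections that the failed request had already ended.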

### If a status check or the unlink endpoint refuses a request

| Status | Status check | Unlink endpoint |
| ----- | ----- | ----- |
| `400` | `oauth_app_id` isn’t in the form of a client ID, or the beta header is missing | `oauth_app_id` is missing or isn’t in the form of a client ID |
| `401` | The credential is missing or invalid, or its federation rule doesn’t grant `workspace:developer` | The same |
| `403` | The caller isn’t the operator service account of the app in `oauth_app_id`, or it uses a token of that account that’s limited to one session | The same |
| `404` | The user profile doesn’t exist | The user profile doesn’t exist, or the beta header is missing |
| `503` | Retry with backoff | See [If the unlink endpoint returns a 503](https://platform.claude.com/docs/en/manage-claude/oauth-apps/linked-billing/manage-customers#if-an-unlink-returns-a-503) |

The revocation request’s own errors are in [Errors from the revocation endpoint](https://platform.claude.com/docs/en/manage-claude/oauth-apps/endpoints-and-parameters#errors-from-the-revocation-endpoint).
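For a status check, only the `503` row calls for a retry. This sketch uses exponential backoff with random jitter as one possible policy. The function, the `send` callback, the number of attempts, and the delays are assumptions, not documented limits.

```python
import random
import time
from typing import Callable


def check_with_backoff(
    send: Callable[[], tuple],  # hypothetical: returns (status code, parsed body)
    attempts: int = 5,  # assumed value
    base_delay: float = 0.5,  # assumed value, in seconds
    sleep: Callable[[float], None] = time.sleep,
) -> dict:
    """Retry a status check on 503 and fail at once on any other error."""
    for attempt in range(attempts):
        status, body = send()
        if status == 200:
            return body
        if status != 503:
            # 400, 401, 403, and 404 need a fix to the request or credential
            raise RuntimeError(f"Status check refused: {status}")
        if attempt < attempts - 1:
            # Wait a random time up to a limit that doubles on each attempt
            sleep(random.uniform(0, base_delay * 2**attempt))
    raise RuntimeError(f"Status check returned 503 on all {attempts} attempts")
```

Don’t reuse this loop for the unlink endpoint without care, because a repeated unlink can end a newer connection.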

### If you read usage from your back end

The [Usage and Cost Analytics API](https://platform.claude.com/docs/en/manage-claude/usage-cost-analytics-api) reports usage for each user profile. Like the Console, it counts both the requests that you pay for and those that your customer pays for.

Call it with an Admin API credential, such as an OAuth access token with the `org:admin` scope or an [Admin API key](https://platform.claude.com/docs/en/manage-claude/admin-api#authentication). Don’t use your operator service account: its federation rule grants `workspace:developer` by default, not `org:admin`. Don’t add `org:admin` to it, because that scope covers the whole Admin API.

To get one row for each user profile, call the [usage endpoint](https://platform.claude.com/docs/en/manage-claude/usage-cost-analytics-api#usage-endpoint) or the [cost endpoint](https://platform.claude.com/docs/en/manage-claude/usage-cost-analytics-api#cost-endpoint). Group by `user_profile_id` alone, and leave out `time_bucket_width`. Only a profile with usage in the time range gets a row. A row with a null `user_profile_id` holds usage that named no profile, and usage that’s metered outside requests, such as code execution container time.

On the cost endpoint, you can infer who paid from two fields:

| Field | A request you pay for | A request your customer pays for |
| ----- | ----- | ----- |
| `amount` | Its cost, the same measure as **Your spend** | 0 |
| `list_amount` | Its list price | Its list price |

The API has no field or filter for who paid. A row whose `amount` is 0 and whose `list_amount` is above 0 usually means that the customer paid for all of it. For how late the data can be, see [Data freshness](https://platform.claude.com/docs/en/manage-claude/usage-cost-analytics-api#data-freshness).
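As a minimal sketch, this example applies that rule to one cost row grouped by `user_profile_id`. The function and its labels are hypothetical.

```python
from decimal import Decimal


def infer_payer(row: dict) -> str:
    """Guess who paid for a cost row (hypothetical helper and labels)."""
    if row.get("user_profile_id") is None:
        return "no_profile"  # named no profile, or metered outside requests

    amount = Decimal(str(row["amount"]))
    list_amount = Decimal(str(row["list_amount"]))

    if amount > 0:
        return "you_paid_some_or_all"  # a row can mix both kinds of request
    if list_amount > 0:
        return "customer_likely_paid_all"
    return "no_cost"
```

The sketch doesn’t subtract `amount` from `list_amount` to estimate the customer’s share, because `amount` is your cost and might differ from the list price.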

### For agents

* Treat a `connection_status` of `null` or a `type` that you don’t recognize as unknown.
* Treat a `last_revoked_reason.type` that you don’t recognize as `other`.
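A minimal sketch of both rules follows. The function names are hypothetical, and the set of recognized reasons holds only the two examples on this page.

```python
from typing import Optional

KNOWN_STATUSES = {"connected", "disconnected", "not_connected"}
# Assumption: your code recognizes only the two example reasons
KNOWN_REASONS = {"revoked_by_admin", "revoked_by_app_owner"}


def normalize_status(connection_status: Optional[dict]) -> str:
    """Map a null status or an unrecognized type to "unknown"."""
    status_type = (connection_status or {}).get("type")
    return status_type if status_type in KNOWN_STATUSES else "unknown"


def normalize_reason(last_revoked_reason: Optional[dict]) -> str:
    """Map a missing or unrecognized reason type to "other"."""
    reason_type = (last_revoked_reason or {}).get("type")
    return reason_type if reason_type in KNOWN_REASONS else "other"
```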

## Next steps

<CardGroup cols={1}>
  <Card title="Test and publish your app" icon="rocket" href="https://platform.claude.com/docs/en/manage-claude/oauth-apps/linked-billing/test-and-publish">
    Add test users, publish your app, and change or delete it
  </Card>
</CardGroup>