---
title: Set up your app for Linked billing
url: https://platform.claude.com/docs/en/manage-claude/oauth-apps/linked-billing/set-up-your-app
description: Register your product as an OAuth app in the Claude Console and give your back end an identity that can bill your customers with Linked billing.
featureMetadata:
  status: beta
  betaHeader: user-profiles-billing-2026-10-01
  supportedModels:
    - claude-fable-5-2
    - claude-mythos-5-2
    - claude-fable-5-1
    - claude-mythos-5-1
    - claude-fable-5
    - claude-mythos-5
    - claude-mythos-preview
    - claude-opus-5-6
    - claude-opus-5-5
    - claude-opus-5
    - claude-sonnet-5-6
    - claude-sonnet-5-5
    - claude-sonnet-5
    - claude-haiku-5-5
    - claude-haiku-4-5-20251001
    - claude-opus-4-8
    - claude-opus-4-7
    - claude-opus-4-6
    - claude-sonnet-4-6
    - claude-opus-4-5-20251101
  supportedPlatforms:
    Claude API:
      availability: beta
      note: Only requests that send `billing_policy` need the beta header.
---

<Warning>
  Claude Platform OAuth is a Beta Service: prerelease software provided under your agreement with Anthropic, such as the [Commercial Terms of Service](https://www.anthropic.com/legal/commercial-terms), and the [Service Specific Terms](https://www.anthropic.com/legal/service-specific-terms). Endpoints, parameters, and behavior can change during the beta. It might not be suitable for production use.
</Warning>

With [Linked billing](https://platform.claude.com/docs/en/manage-claude/oauth-apps/linked-billing), your customers pay for the Claude usage in your product through their own Claude organization. Before any customer can link, you set up your app once in the Claude Console.

When you’re done, your app has a client ID, [client authentication](https://platform.claude.com/docs/en/manage-claude/oauth-apps/linked-billing/set-up-your-app#set-up-client-authentication), an [operator service account](https://platform.claude.com/docs/en/manage-claude/oauth-apps/linked-billing/set-up-your-app#service-account), and a [default workspace](https://platform.claude.com/docs/en/manage-claude/oauth-apps/linked-billing/set-up-your-app#default-workspace). You’ve also chosen [whether to get refresh tokens](https://platform.claude.com/docs/en/manage-claude/oauth-apps/linked-billing/set-up-your-app#choose-whether-to-get-refresh-tokens). The end of the page covers changes to an app that customers already use.

## Before you begin

* **The Admin role:** You need the Admin role in your Claude organization for every step on this page.
* **An identity provider for your back end:** Your back end proves who it is with short-lived tokens from your own identity provider, through Workload Identity Federation.
* **An organization that Anthropic bills directly:** Your organization must pay Anthropic directly for its API usage, through prepaid credits or invoiced billing. An organization billed through a cloud marketplace can’t bill customers this way.

If your identity provider isn’t among the [identity providers](https://platform.claude.com/docs/en/manage-claude/workload-identity-federation#identity-providers), you can register any OpenID Connect provider as a [federation issuer](https://platform.claude.com/docs/en/manage-claude/workload-identity-federation#federation-issuers).

## Create the app

The app is your product’s registration with Anthropic. It ties your redirect URI, the address in your product that receives the browser after a customer approves, to a client ID.

1. On the [OAuth apps](https://platform.claude.com/customers/oauth-apps) page in the Console, click **Create**.

2. Enter your app’s name and redirect URI.

   * **Name:** Customers see it when they approve, so start it with your product’s name, as “Example Analytics for Claude” does. It can’t start with “Claude” or “Anthropic” or a look-alike, and it can’t put “official” next to either.
   * **Redirect URI:** The address must follow the [redirect URI rules](https://platform.claude.com/docs/en/manage-claude/oauth-apps/endpoints-and-parameters#redirect-uri-rules).

3. Under **What the app can do**, make sure that **Bill and link to organizations** is selected. This gives the app the `billing:attribution` scope, which lets it bill your customers.

4. Select the **I accept Linked Billing Terms on behalf of** checkbox for your organization and click **Continue**. The checkbox refers to the [Linked Billing Beta Terms](https://www.anthropic.com/legal/linked-billing-terms).

5. When the dialog box asks for client authentication, click **Skip for now**. On the **API authentication** screen, click **Skip for now** again. The Console creates the app, and you fill in the settings of both screens later on this page. Until then, the app’s page warns about what to set up next.

6. Copy the **Client ID** at the top of the app’s page. It starts with `clid_`. Every request to `auth.claude.com`, Anthropic’s authorization server, carries it, including the redirect that sends a customer to the approval page. The client ID is public.

7. On the **Appearance** tab, enter your homepage and click **Save changes**.

8. Upload your logo: a square PNG or JPEG file, 256 to 2,048 pixels a side and at most 2 MB. The Console saves it immediately. Without a logo, customers see your app’s initials.

A new app starts in testing. Until it’s live, only people on its **Test users** list can link it: see [Publish the app](https://platform.claude.com/docs/en/manage-claude/oauth-apps/linked-billing/test-and-publish#publish-the-app).
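
To catch a rejected name or logo before you open the Console, you can check the rules from these steps locally. The following is a minimal sketch with hypothetical function names. It assumes that 2 MB means 2,000,000 bytes, the stricter reading, and it doesn’t detect look-alike names, so the Console’s own check still decides.

```python
import re

MAX_LOGO_BYTES = 2_000_000  # Assumption: 2 MB read as decimal megabytes


def name_problems(name: str) -> list[str]:
    """Hypothetical helper: list the naming rules that `name` breaks."""
    problems = []
    if re.match(r"\s*(claude|anthropic)", name, re.IGNORECASE):
        problems.append("starts with Claude or Anthropic")
    # "official" directly before or after either name. Look-alikes aren't covered.
    adjacent = r"\bofficial\W+(claude|anthropic)|(claude|anthropic)\W+official\b"
    if re.search(adjacent, name, re.IGNORECASE):
        problems.append("puts official next to Claude or Anthropic")
    return problems


def logo_problems(file_type: str, width: int, height: int, size: int) -> list[str]:
    """Hypothetical helper: list the logo rules that a file breaks (size in bytes)."""
    problems = []
    if file_type.upper() not in {"PNG", "JPEG"}:
        problems.append("not PNG or JPEG")
    if width != height:
        problems.append("not square")
    if not (256 <= width <= 2048 and 256 <= height <= 2048):
        problems.append("not 256 to 2,048 pixels a side")
    if size > MAX_LOGO_BYTES:
        problems.append("larger than 2 MB")
    return problems
```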

## Set up client authentication

Your back end proves that a request to `auth.claude.com` comes from your app by sending a client assertion. A client assertion is a short-lived JWT that your identity provider issues to your back end. To set up client authentication, follow these steps:

<Steps>
  <Step title="Select your identity provider">
    On the app’s **Client authentication** tab, select your **Identity provider**, the issuer that signs your back end’s tokens, such as AWS, Google Cloud, or Kubernetes. To add one, click **Register a new issuer**, fill it in, and click **Register**, or see [Workload Identity Federation](https://platform.claude.com/docs/en/manage-claude/workload-identity-federation).
  </Step>

  <Step title="Set which tokens match">
    Set a **Subject pattern** that your back end’s tokens match in their `sub` claim, or set claim conditions under **Advanced match options**. `auth.claude.com` accepts any token from your identity provider that matches them, so make them as narrow as your back end allows. For the pattern’s syntax, see [Rule matching semantics](https://platform.claude.com/docs/en/manage-claude/wif-reference#rule-matching-semantics).
  </Step>

  <Step title="Save the settings">
    Click **Save**. The tab then displays the **Expected audience**.
  </Step>

  <Step title="Issue client assertions">
    Have your identity provider issue your back end’s client assertions with exactly that audience in their `aud` claim. Anyone who intercepts a client assertion can use it until it expires, so keep its lifetime short and within your issuer’s [maximum lifetime](https://platform.claude.com/docs/en/manage-claude/wif-reference#jwt-verification), which is 1 hour by default.
  </Step>
</Steps>

For every claim that a client assertion must contain, see [Client assertion claims](https://platform.claude.com/docs/en/manage-claude/oauth-apps/endpoints-and-parameters#client-assertion-claims).
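
While you configure your identity provider, it can help to inspect a token that it issues. This minimal sketch decodes the JWT payload and checks the `aud` claim, the `sub` claim, and the lifetime. The function names are hypothetical. It assumes that the lifetime is `exp` minus `iat` and that your audience must be the token’s only one. It doesn’t verify the signature or check every required claim.

```python
import base64
import json


def read_claims(jwt: str) -> dict:
    """Hypothetical helper: decode a JWT payload WITHOUT verifying its signature."""
    payload = jwt.split(".")[1]
    padded = payload + "=" * (-len(payload) % 4)  # JWTs drop base64 padding
    return json.loads(base64.urlsafe_b64decode(padded))


def assertion_problems(
    jwt: str, expected_audience: str, max_lifetime: int = 3600
) -> list[str]:
    """Hypothetical helper: list likely configuration mistakes in a token."""
    claims = read_claims(jwt)
    problems = []
    aud = claims.get("aud")
    audiences = aud if isinstance(aud, list) else [aud]  # aud is a string or a list
    if audiences != [expected_audience]:  # Assumption: no extra audiences
        problems.append("aud isn't exactly the Expected audience")
    if not claims.get("sub"):
        problems.append("sub is missing")
    if "iat" not in claims or "exp" not in claims:
        problems.append("iat or exp is missing")
    elif claims["exp"] - claims["iat"] > max_lifetime:  # Assumption: exp - iat
        problems.append("lifetime is too long")
    return problems
```

Run a check like this only where the token already lives, and don’t log the token itself: it works for anyone who holds it until it expires.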

## Give your back end an identity

Your back end calls the Claude API as a service account, which is a non-human account in your Claude organization. The one that you choose as the app’s operator is the only account that can bill your linked customers. It bills in one of two ways:

* With its own credential, naming a customer’s [user profile](https://platform.claude.com/docs/en/manage-claude/user-profiles)
* Through a customer’s [own OAuth access token](https://platform.claude.com/docs/en/manage-claude/oauth-apps/linked-billing/credential-for-each-customer), which counts as that account and can bill only that customer

### Choose the operator service account

The service account authenticates with its own federation rule, which is separate from client authentication. Client authentication proves that a request to `auth.claude.com` comes from your app. The federation rule lets your back end call the Claude API as the service account.

1. [Create a service account and its federation rule](https://platform.claude.com/docs/en/manage-claude/workload-identity-federation#set-up-federation).

   * **An account of its own:** Use a service account that isn’t the operator of another app, because each app needs its own.
   * **The rule’s scope:** Keep the default scope, `workspace:developer`, which your back end needs to create user profiles, check whether customers are linked, and unlink them. Don’t add `org:admin`, which covers the whole Admin API.
   * **The rule’s audience:** If you leave it blank, it usually differs from your app’s **Expected audience**, so you need two JWTs: see [when the two audiences differ](https://platform.claude.com/docs/en/manage-claude/oauth-apps/linked-billing/link-and-bill-a-customer#if-the-audiences-differ).

2. On the app’s **Client authentication** tab, under **Operator service account**, select the service account and click **Save**.
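
The audience choice decides how many JWTs your back end requests. In this minimal sketch, `issue_jwt` is a hypothetical stand-in for your identity provider’s token call, and `get_jwts` is a hypothetical helper. It assumes that one JWT can serve both purposes when the two audiences are the same.

```python
from typing import Callable


def get_jwts(
    issue_jwt: Callable[[str], str],  # Hypothetical: audience -> signed JWT
    app_audience: str,  # The app's Expected audience
    rule_audience: str,  # The audience that the federation rule accepts
) -> tuple[str, str]:
    """Return (client assertion, JWT for the federation rule)."""
    client_assertion = issue_jwt(app_audience)
    if rule_audience == app_audience:
        # Assumption: with matching audiences, one JWT covers both uses.
        return client_assertion, client_assertion
    return client_assertion, issue_jwt(rule_audience)
```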

<Warning>
  Once customers are linked, changing or archiving the operator service account can stop some or all billing as your app.
</Warning>

Changing the account stops customers’ OAuth tokens from billing, and archiving it stops all billing as your app. To recover from either, see [If you change the service account](https://platform.claude.com/docs/en/manage-claude/oauth-apps/linked-billing/set-up-your-app#if-you-change-the-service-account).

### Choose the default workspace

Requests that use a customer’s own access token run in one workspace of your organization, the app’s default workspace. Every new app needs one, even if you never use those tokens. In the last step of linking, your back end exchanges a one-time code for a connection to the customer’s organization. Without a default workspace, that exchange fails with `unauthorized_client`. The refusal doesn’t use up the code, so you can set the workspace and send the same code again within its 5-minute lifetime.
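
Because the code survives that refusal, your back end can keep it and try again until it expires. The following is a minimal sketch: `exchange`, `OAuthError`, and the 30-second pause are assumptions for illustration. The retry helps only if someone fixes the app’s setup in the meantime, such as by setting the default workspace, or a saved change reaches `auth.claude.com`, so it logs a warning on each refusal.

```python
import logging
import time
from typing import Callable

CODE_LIFETIME_SECONDS = 5 * 60


class OAuthError(Exception):
    """Hypothetical: carries the OAuth error code from the response."""

    def __init__(self, error: str):
        super().__init__(error)
        self.error = error


def exchange_with_retry(
    exchange: Callable[[str], dict],  # Hypothetical: your code exchange request
    code: str,
    issued_at: float,  # Estimated time the code was issued, in epoch seconds
    pause: float = 30,  # Assumption: seconds to wait between attempts
    now: Callable[[], float] = time.time,
    sleep: Callable[[float], None] = time.sleep,
) -> dict:
    deadline = issued_at + CODE_LIFETIME_SECONDS
    while True:
        try:
            return exchange(code)
        except OAuthError as exc:
            # Give up on other errors, or if the code expires before the next try.
            if exc.error != "unauthorized_client" or now() + pause >= deadline:
                raise
            logging.warning(
                "Exchange refused: check the app's operator service account and default workspace"
            )
            sleep(pause)
```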

The setting appears once an operator service account is saved:

1. On the app’s **Client authentication** tab, under the operator service account, find **Default workspace for platform auth mode OAuth tokens** (the app’s `connection_token_workspace_id` setting) and click **Choose workspace**.
2. Select a workspace that isn’t archived and that the service account is a member of, and click **Save**. Every service account is a member of your organization’s built-in workspace named **Default**, so you can always select that one.

<Warning>
  Once a customer is linked, don’t archive the app’s default workspace: archiving revokes every OAuth token that runs in it, and it can’t be undone.
</Warning>

To use another workspace, follow [If you move to another workspace](https://platform.claude.com/docs/en/manage-claude/oauth-apps/linked-billing/set-up-your-app#if-you-move-to-another-workspace).

## Choose whether to get refresh tokens

Each connection gives you an access token for its customer, which can bill only that customer and expires within 1 hour. A refresh token gets new access tokens without asking the customer again. Whether you need refresh tokens depends on how your back end bills:

* **Only with the operator service account’s own credential:** Leave **Offline access** off.
* **With customers’ own access tokens:** Turn on **Offline access**. You bill this way if code that you don’t fully control calls Claude for a customer, such as an agent in a sandbox. You also bill this way if you want every billed request to use the customer’s own access token.

To get refresh tokens, go to the app’s **Permissions** tab and turn on **Offline access**, which lets you ask for the `offline_access` scope. Then, ask for `billing:attribution offline_access` when you [send each customer to approve](https://platform.claude.com/docs/en/manage-claude/oauth-apps/linked-billing/link-and-bill-a-customer#send-them-to-approve). Turn it on before your customers link. If you turn it on later, each linked customer must [approve again](https://platform.claude.com/docs/en/manage-claude/oauth-apps/linked-billing/set-up-your-app#implementation-details) to give you a refresh token. You don’t unlink them first.
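
This minimal sketch turns that choice into the scope value that you ask for. The helper name is hypothetical. The value is a space-separated list that goes in the `scope` field of the pushed authorization request.

```python
def scopes_to_request(bills_with_customer_tokens: bool) -> str:
    """Hypothetical helper: build the space-separated scope value."""
    scopes = ["billing:attribution"]
    if bills_with_customer_tokens:
        # Requires Offline access to be on in the app's Permissions tab.
        scopes.append("offline_access")
    return " ".join(scopes)


# The value goes in the `scope` field of the pushed authorization request.
print(scopes_to_request(True))
# billing:attribution offline_access
```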

If the **Permissions** tab also lists the deprecated scope `org:billing_attribution`, removing it can’t be undone: see [If you still use the deprecated scope](https://platform.claude.com/docs/en/manage-claude/oauth-apps/linked-billing/set-up-your-app#if-you-still-use-the-deprecated-scope).

## Check the result

On the app’s page in the Console, confirm the following:

* The page displays no warning that the app can’t authenticate.
* The **Client authentication** tab displays your identity provider and its **Expected audience**.
* The same tab displays your operator service account and the app’s default workspace.
* The **Permissions** tab displays `billing:attribution` turned on under **Billing**.
* If you chose refresh tokens, the **Permissions** tab also displays **Offline access** turned on.

A saved change can take a few minutes to reach `auth.claude.com`. Wait a few minutes after your last change before you link a customer.

## Decide whether to use a separate test app

A new app starts in testing, so you can try linking with your production app and its test users. You can also register a separate app for testing. Each app has its own connections, test users, status, and operator service account.

<Warning>
  Keep Linked billing on one production app for as long as you offer it: a customer’s connection works only with the app that they linked.
</Warning>
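
If you run a test app next to a production app, one way to keep their connections apart is to store each connection with the client ID of the app that the customer linked. The record, its fields, and the helper in this minimal sketch are hypothetical.

```python
from dataclasses import dataclass


@dataclass(frozen=True)
class Connection:
    """Hypothetical record in your own database."""

    customer: str
    connection_id: str
    client_id: str  # The app that the customer linked


def connections_for_app(
    connections: list[Connection], client_id: str
) -> list[Connection]:
    """Keep only the connections that work with the given app."""
    return [c for c in connections if c.client_id == client_id]
```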

## Rules and special cases

These cases come up when you change an app that customers already use or when your app still uses the deprecated scope. Two terms recur:

* **Approve again:** Send the customer through the same approval as when they first linked. Use their existing user profile, and don’t unlink them first.
* **Link again:** Follow [Link a customer again](https://platform.claude.com/docs/en/manage-claude/oauth-apps/linked-billing/manage-customers#link-a-customer-again), which covers each case.

### If you change scopes

To give a linked customer a refresh token:

1. Turn on **Offline access** on the **Permissions** tab.
2. Have the customer approve again, asking for the scopes `billing:attribution offline_access`.
3. Replace the stored connection ID with the new one that the code exchange returns.
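
The last step can be sketched as a single update that keeps the customer’s user profile and swaps in the values from the new code exchange. The `Link` record, its fields, and the in-memory store are hypothetical stand-ins for your own database.

```python
from dataclasses import dataclass, replace
from typing import Optional


@dataclass(frozen=True)
class Link:
    """Hypothetical record of one linked customer."""

    user_profile_id: str
    connection_id: str
    access_token: str
    refresh_token: Optional[str] = None


def apply_new_approval(
    store: dict[str, Link],  # Hypothetical: customer -> Link
    customer: str,
    connection_id: str,
    access_token: str,
    refresh_token: str,
) -> None:
    """Replace the connection ID and tokens together, keeping the user profile."""
    store[customer] = replace(
        store[customer],
        connection_id=connection_id,
        access_token=access_token,
        refresh_token=refresh_token,
    )
```

Writing the three values together avoids pairing a new token with the earlier connection ID.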

If a pushed authorization request asks for a scope that the app doesn’t have, `auth.claude.com` refuses it with `invalid_scope`. The same refusal happens in the few minutes after you change the app’s scopes, before the change reaches `auth.claude.com`: wait and send the request again.
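
To tell the two cases apart, you can retry only shortly after a scope change and otherwise treat the error as a configuration problem. In this minimal sketch, the helper is hypothetical and you choose how long after the change to keep retrying.

```python
from typing import Optional


def should_retry(
    error: str,
    seconds_since_scope_change: Optional[float],
    retry_window_seconds: float,  # How long you keep retrying after a change
) -> bool:
    """Hypothetical helper: retry invalid_scope only right after a scope change."""
    if error != "invalid_scope" or seconds_since_scope_change is None:
        return False  # Another error, or no recent change: check the app's scopes
    return seconds_since_scope_change < retry_window_seconds
```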

### If you change the service account

After you change or archive the operator service account, `auth.claude.com` refuses every refresh of a working token with `unauthorized_client`. A token that was already revoked or has expired gets `invalid_grant` after a change and can get either error after an archive.
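
A refresh job can use these errors to decide where to look first. This minimal sketch covers only the two errors named here. The helper and its return values are hypothetical, and either error can have other causes.

```python
def where_to_look(error: str) -> str:
    """Hypothetical helper: map a refresh error to the first thing to check."""
    if error == "unauthorized_client":
        # Points at the app's setup. It doesn't prove that the token still works:
        # after an archive, a revoked or expired token can get this error too.
        return "operator service account"
    if error == "invalid_grant":
        # The token no longer works, for example because it was revoked or expired.
        return "this customer's link"
    return "error response"  # Not covered by this sketch
```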

**If you changed it:**

| Request | Result |
| ----- | ----- |
| With a customer’s access token that you already hold, or as the earlier service account | Stops billing customers shortly after the change |
| As the new operator service account | Can still bill your linked customers unless you [turned off operator-only authentication](https://platform.claude.com/docs/en/manage-claude/oauth-apps/linked-billing/credential-for-each-customer#turn-off-operator-only-authentication), which lets only customers’ own access tokens bill |

To recover, make sure that your back end authenticates as the new operator service account. The account must be a member of the app’s default workspace. Then, link again each customer whose tokens you use. Customers whom you bill only as the operator service account need nothing more.

**If you archived it:** Nothing can bill as your app, and `auth.claude.com` refuses every code exchange, until the app has a new operator service account. The Console says that the service account no longer exists and displays a **Delete app** button, but you don’t need to delete the app. If the app’s default workspace is archived too, the Console can’t select a new service account: contact [Anthropic support](https://support.claude.com/en/articles/9015913-how-to-get-support).

A person with the Admin or Billing role at each customer has to link again, so agree on a time with them first. Then:

1. [Unlink each linked customer in the Console](https://platform.claude.com/docs/en/manage-claude/oauth-apps/linked-billing/manage-customers#unlink-a-customer). The unlink endpoint can’t do this, because it needs the archived account.
2. Create [another operator service account](https://platform.claude.com/docs/en/manage-claude/oauth-apps/linked-billing/set-up-your-app#service-account) and its federation rule. It must be a member of the app’s default workspace.
3. On the app’s **Client authentication** tab, click **Change** under **Operator service account**. Select the new service account and click **Change service account**.
4. Make sure that your back end authenticates as the new service account, and wait a few minutes.
5. Have each customer link again with their existing user profile, and store the new connection ID and OAuth tokens in place of the earlier ones.
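
The two recovery paths differ in which customers need action. This minimal sketch lists them from your own records. The helper, the `uses_tokens` mapping, and the action labels are hypothetical.

```python
def recovery_plan(uses_tokens: dict[str, bool], archived: bool) -> dict[str, str]:
    """Hypothetical helper: customer -> action after an operator change or archive.

    `uses_tokens` maps each linked customer to whether you use their OAuth tokens.
    """
    if archived:
        # Every linked customer is affected.
        return {c: "unlink in the Console, then link again" for c in uses_tokens}
    # After a change, customers billed only as the operator need nothing more.
    return {c: "link again" for c, uses in uses_tokens.items() if uses}
```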

### If you move to another workspace

Requests with a customer’s own access token run in the app’s default workspace. To move to another one, follow these steps in order. Don’t archive the earlier workspace before step 6: archiving revokes its customers’ OAuth tokens.

1. Make sure that the operator service account is a member of the new workspace.
2. On the app’s **Client authentication** tab, click **Change workspace**, select the new workspace, and click **Save**.
3. Wait a few minutes for the change to reach `auth.claude.com`. A refresh during the wait can return tokens that still run in the earlier workspace.
4. Refresh the OAuth tokens of every customer who has a refresh token.
5. Have each customer without a refresh token approve again with the same scope.
6. If you no longer need the earlier workspace, archive it.
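
Steps 4 and 5 can be sketched as one pass over your customers, run after the wait in step 3. Here, `refresh` and `request_approval` are hypothetical stand-ins for your own token refresh and for prompting a customer to approve again.

```python
from typing import Callable


def move_customers(
    has_refresh_token: dict[str, bool],  # Hypothetical: customer -> flag
    refresh: Callable[[str], None],  # Hypothetical: refresh and store the tokens
    request_approval: Callable[[str], None],  # Hypothetical: prompt the customer
) -> list[str]:
    """Return the customers who still have to approve again."""
    waiting = []
    for customer, refreshable in has_refresh_token.items():
        if refreshable:
            refresh(customer)  # An exception here stops the pass
        else:
            request_approval(customer)
            waiting.append(customer)
    return waiting
```

Archive the earlier workspace only after every refresh has succeeded and every returned customer has approved again.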

If you archived the earlier workspace too soon, immediately stop refreshing the tokens of its customers. What happens next depends on the customer:

| When | Customer with a refresh token | Customer without one |
| ----- | ----- | ----- |
| Before you choose a new default workspace | Refreshes get `invalid_grant` | The access token stops working within a few minutes |
| After you choose one | A refresh ends the connection | Stays linked |

Once you choose a new default workspace, link again each customer who had a refresh token, and have each customer without one approve again.
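
A guard in your refresh job can keep it from ending these connections. This minimal sketch assumes that you record the workspace that each customer’s tokens run in. Both helpers and their return values are hypothetical.

```python
def may_refresh(token_workspace: str, archived_workspaces: set[str]) -> bool:
    """Hypothetical guard: skip tokens that ran in an archived workspace."""
    # Assumption: token_workspace comes from your own records.
    return token_workspace not in archived_workspaces


def next_action(had_refresh_token: bool, new_default_chosen: bool) -> str:
    """Hypothetical helper: recovery step for a customer of the archived workspace."""
    if not new_default_chosen:
        return "choose a new default workspace first"
    return "link again" if had_refresh_token else "approve again"
```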

### If you still use the deprecated scope

An app created before `billing:attribution` existed can have the deprecated scope `org:billing_attribution`. A customer who approved only that scope gets no token of their own, so you bill them only as the operator service account:

* The code exchange returns an `access_token`, but it isn’t a customer’s own access token. Don’t use it as one.
* Billing them stops when their connection ends or when you [turn off operator-only authentication](https://platform.claude.com/docs/en/manage-claude/oauth-apps/linked-billing/credential-for-each-customer#turn-off-operator-only-authentication).
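
To avoid storing that value as a customer’s token, you can check which scope the customer approved. This minimal sketch uses a hypothetical helper and assumes that you remember the scope you asked for in each approval.

```python
from typing import Optional


def customer_access_token(approved_scope: str, response: dict) -> Optional[str]:
    """Hypothetical helper: return the token only if it's the customer's own."""
    # Assumption: approved_scope is the space-separated scope that you asked for.
    if "billing:attribution" not in approved_scope.split():
        return None  # Deprecated scope only: bill as the operator service account
    return response["access_token"]
```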

Two rules apply to the deprecated scope:

* **Send it alone:** A pushed authorization request that combines it with `billing:attribution` or `offline_access` gets `invalid_scope`.
* **Removing it is final:** If you remove `org:billing_attribution` on the **Permissions** tab, you can’t add it back.
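
You can enforce the first rule before you send a request. The helper in this minimal sketch is hypothetical, and it checks only this rule, not whether the app has the scopes.

```python
DEPRECATED_SCOPE = "org:billing_attribution"
INCOMPATIBLE_SCOPES = {"billing:attribution", "offline_access"}


def check_scope(scope: str) -> str:
    """Hypothetical helper: reject a mix of the deprecated and current scopes."""
    requested = set(scope.split())
    if DEPRECATED_SCOPE in requested and requested & INCOMPATIBLE_SCOPES:
        raise ValueError(f"send {DEPRECATED_SCOPE} alone")
    return scope
```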

To give such a customer their own tokens:

1. On the app’s **Permissions** tab, turn on `billing:attribution` under **Billing** and turn on **Offline access**.
2. Make sure that the app has a [default workspace](https://platform.claude.com/docs/en/manage-claude/oauth-apps/linked-billing/set-up-your-app#default-workspace).
3. Have the customer approve again, asking for `billing:attribution offline_access`.

## Next steps

<CardGroup cols={1}>
  <Card title="Link your Claude organization button" icon="link" href="https://platform.claude.com/docs/en/manage-claude/oauth-apps/buttons#linked-billing">
    The button that sends a customer from your product to approve your app
  </Card>
</CardGroup>