---
title: Test and publish your app
url: https://platform.claude.com/docs/en/manage-claude/oauth-apps/linked-billing/test-and-publish
description: Add test users, publish your Linked billing app so that any eligible customer can link it, and change the app once customers depend on it.
featureMetadata:
  status: beta
  betaHeader: user-profiles-billing-2026-10-01
  supportedModels:
    - claude-fable-5-2
    - claude-mythos-5-2
    - claude-fable-5-1
    - claude-mythos-5-1
    - claude-fable-5
    - claude-mythos-5
    - claude-mythos-preview
    - claude-opus-5-6
    - claude-opus-5-5
    - claude-opus-5
    - claude-sonnet-5-6
    - claude-sonnet-5-5
    - claude-sonnet-5
    - claude-haiku-5-5
    - claude-haiku-4-5-20251001
    - claude-opus-4-8
    - claude-opus-4-7
    - claude-opus-4-6
    - claude-sonnet-4-6
    - claude-opus-4-5-20251101
  supportedPlatforms:
    Claude API:
      availability: beta
      note: Only requests that send `billing_policy` need the beta header.
---

<Warning>
  Claude Platform OAuth is a Beta Service: prerelease software provided under your agreement with Anthropic, such as the [Commercial Terms of Service](https://www.anthropic.com/legal/commercial-terms), and the [Service Specific Terms](https://www.anthropic.com/legal/service-specific-terms). Endpoints, parameters, and behavior can change during the beta. It might not be suitable for production use.
</Warning>

A new [Linked billing](https://platform.claude.com/docs/en/manage-claude/oauth-apps/linked-billing) app starts in testing, where only the [test users](https://platform.claude.com/docs/en/manage-claude/oauth-apps/linked-billing/test-and-publish#manage-test-users) you name can link their organizations to it. To open it to your customers, you prove your domain and [publish the app](https://platform.claude.com/docs/en/manage-claude/oauth-apps/linked-billing/test-and-publish#publish-the-app), and Anthropic reviews it. This page also covers how the [spend cap works while you test](https://platform.claude.com/docs/en/manage-claude/oauth-apps/linked-billing/test-and-publish#caps-while-testing) and how to change or delete the app.

The [OAuth apps](https://platform.claude.com/customers/oauth-apps) page in the Claude Console displays each app’s status:

| Status | What it means |
| ----- | ----- |
| **Testing** | You haven’t published the app |
| **In review** | Anthropic is reviewing the app or a change to it |
| **Not approved** | Anthropic reviewed the app or the change and didn’t approve it |
| **Active** | The app is live: any [eligible customer](https://platform.claude.com/docs/en/manage-claude/oauth-apps/linked-billing#eligible-customers) can link to it |

If Anthropic invoices your organization for its API usage, your app skips the review: see [If your organization has invoiced billing](https://platform.claude.com/docs/en/manage-claude/oauth-apps/linked-billing/test-and-publish#with-invoiced-billing).
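
The statuses differ mainly in who can create a new link. The following Python sketch models that rule, which can help when you write onboarding messages or tests. `AppStatus` and `can_start_link` are hypothetical names, not part of any Anthropic SDK, and the sketch ignores other requirements such as the person’s role in their organization.

```python
from enum import Enum


class AppStatus(Enum):
    """Hypothetical enum whose values mirror the Console's status labels."""

    TESTING = "Testing"
    IN_REVIEW = "In review"
    NOT_APPROVED = "Not approved"
    ACTIVE = "Active"


def can_start_link(status: AppStatus, is_test_user: bool, is_eligible: bool) -> bool:
    """Hypothetical helper: can this person create a new link to the app?"""
    if status is AppStatus.ACTIVE:
        # A live app is open to any eligible customer.
        return is_eligible
    # In every other status, only people on the Test users list can link.
    return is_test_user
```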

## Before you begin

You need the Admin role in your organization and an app that’s [set up for Linked billing](https://platform.claude.com/docs/en/manage-claude/oauth-apps/linked-billing/set-up-your-app).

## Manage test users

Until your app is live, its **Who can link** setting reads **Test users only**, and you can’t change it. Only the people on its **Test users** list can link their organizations to it, and each app has its own list. The approval page refuses anyone else, and if they go back to your app, your app receives [`access_denied`](https://platform.claude.com/docs/en/manage-claude/oauth-apps/linked-billing/errors#access-denied). Each person who links while the app isn’t live must set a monthly spend cap of $50 USD or less: see [Caps while testing](https://platform.claude.com/docs/en/manage-claude/oauth-apps/linked-billing/test-and-publish#caps-while-testing).
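
Your redirect handler needs to recognize this refusal. The following is a minimal sketch that assumes the result arrives in the standard OAuth 2.0 query parameters (`state`, `code`, and `error`). `classify_callback` and its return values are hypothetical.

```python
import hmac
from urllib.parse import parse_qs, urlsplit


def classify_callback(url: str, expected_state: str) -> str:
    """Hypothetical helper that labels a request to your redirect URI."""
    # Assumption: results use the standard OAuth 2.0 query parameters.
    params = parse_qs(urlsplit(url).query)

    # Reject the request if the state doesn't match the value you sent.
    state = params.get("state", [""])[0]
    if not hmac.compare_digest(state.encode(), expected_state.encode()):
        return "bad_state"

    error = params.get("error", [""])[0]
    if error == "access_denied":
        return "denied"
    if error or "code" not in params:
        return "error"
    return "approved"
```

In OAuth 2.0, `access_denied` also covers a person who declines the request, so avoid telling the person that they’re missing from the **Test users** list as if it were the only possible cause.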

### Add test users

Testing uses real money: Anthropic charges each test user’s organization for the requests that you bill to it, as it does for any customer. A test user [links an organization](https://platform.claude.com/docs/en/manage-claude/oauth-apps/linked-billing/link-and-bill-a-customer) where they have the Admin or Billing role. Until the app is live, that organization can be the one that owns the app. To test the app yourself, see [what a test customer needs](https://platform.claude.com/docs/en/manage-claude/oauth-apps/linked-billing/link-and-bill-a-customer#before-you-begin).

To add test users, follow these steps:

1. Open the app from the [OAuth apps](https://platform.claude.com/customers/oauth-apps) page in the Console.
2. On the **Settings** tab, find the **Test users** list under **Who can link**.
3. Enter the email address of a test user’s Claude account and click **Add**. Repeat for each test user.
4. Click **Save changes**.

The list has these rules:

* It holds up to 10 people.
* An address must match the account’s address exactly, but letter case doesn’t matter. `name+test@example.com` is a different address from `name@example.com`.
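
If you keep your own copy of the list, the rules above can be sketched as follows. The function names are hypothetical, and ignoring a repeated address is an assumption of this sketch, not documented Console behavior.

```python
MAX_TEST_USERS = 10


def same_address(a: str, b: str) -> bool:
    """Hypothetical helper: exact match, except for letter case."""
    # A "+test" suffix is kept, so it makes a different address.
    return a.lower() == b.lower()


def add_test_user(test_users: list[str], address: str) -> list[str]:
    """Hypothetical helper: return a new list that includes the address."""
    # Assumption: an address that is already on the list is ignored.
    if any(same_address(existing, address) for existing in test_users):
        return list(test_users)
    if len(test_users) >= MAX_TEST_USERS:
        raise ValueError(f"The list holds up to {MAX_TEST_USERS} people")
    return [*test_users, address]
```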

If Anthropic has [limited your organization to billing customers](https://platform.claude.com/docs/en/manage-claude/oauth-apps/linked-billing#limited-to-billing-customers), a link to the organization that owns the app works only in the **Testing** status. After you publish the app, requests billed through that link get [`linked_billing_required`](https://platform.claude.com/docs/en/manage-claude/oauth-apps/linked-billing/errors#linked-billing-required).

### Remove a test user

<Warning>
  Removing a test user ends every connection to your app that they approved.
</Warning>

While a change to a live app is in review, those connections can include one to a customer’s organization. Typically within about 10 seconds, new requests that bill those organizations are refused with [`user_profile_billing_not_authorized`](https://platform.claude.com/docs/en/manage-claude/oauth-apps/linked-billing/errors#user-profile-billing-not-authorized). A request with an ended connection’s access token can get a [`401 authentication_error`](https://platform.claude.com/docs/en/manage-claude/oauth-apps/linked-billing/errors#authentication-error) instead. To remove someone:

1. If the **Settings** tab has unsaved changes, click **Save changes** or **Discard**. The Console doesn’t let you remove a saved test user until you do.
2. Remove the person’s address from the **Test users** list.
3. When the Console asks, click **Remove**. You don’t need to click **Save changes**.
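
Because an ended connection can surface as either error, your app might handle both. This sketch assumes that you already extracted the HTTP status and the error name from the response. `next_action` and the action names are hypothetical.

```python
def next_action(http_status: int, error_name: str, used_connection_token: bool) -> str:
    """Hypothetical helper: choose a response to a failed billed request."""
    if error_name == "user_profile_billing_not_authorized":
        # Billing this organization was refused, so don't retry blindly.
        return "stop_billing_customer"
    if used_connection_token and http_status == 401 and error_name == "authentication_error":
        # The token expired, a refresh replaced it, or it was revoked, so resend
        # with the newest access token or refresh the OAuth tokens.
        return "retry_with_newest_token_or_refresh"
    return "handle_as_other_error"
```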

## Publish the app

When you publish, the Console can ask you to add a DNS record that proves you control your app’s domain. A DNS change can take up to 48 hours to take effect, so start well before you need the app to be live. To set the homepage and get the record early, use the **Prove your domain** step in the checklist on the app’s page.

Before you publish, check the homepage:

* It’s set in the checklist’s **Prove your domain** step or on the **Appearance** tab.
* It’s on a domain of your own. A hosting service’s shared domain doesn’t qualify.
* You can change the DNS records of its domain, unless your organization has already proven that domain.

Also check the following:

* [Client authentication](https://platform.claude.com/docs/en/manage-claude/oauth-apps/linked-billing/set-up-your-app#set-up-client-authentication) is set up. You can’t publish until it is.
* Each redirect URI is on the homepage’s domain (its hostname without a leading `www.`) or a subdomain of it. For the exceptions, see [Domain rules](https://platform.claude.com/docs/en/manage-claude/oauth-apps/linked-billing/test-and-publish#domain-rules).

When you publish, a dialog box might ask you to accept the [Linked Billing Beta Terms](https://www.anthropic.com/legal/linked-billing-terms), which it calls the Linked Billing Terms. To publish the app, follow these steps:

<Steps>
  <Step title="Start the submission">
    Save any unsaved changes on the app’s tabs, because the Console doesn’t let you publish until you do. Then, click **Submit for review** on the app’s page.
  </Step>

  <Step title="Prove your domain">
    If the dialog box displays **Prove your domain**, add the TXT record that it gives you where you manage your domain’s DNS. Then, click **Check**. When the domain reads **Proven**, click **Continue**.
  </Step>

  <Step title="Choose whether to include connectors">
    If the dialog box displays **Include your connectors**, see [Submit connectors with the app’s review](https://platform.claude.com/docs/en/manage-claude/oauth-apps/sign-in-from-your-connector-test#include-connectors) before you select any.
  </Step>

  <Step title="Submit the app">
    If the dialog box displays a checkbox to accept terms, select it. Then, click **Submit for review**.
  </Step>
</Steps>

If the domain doesn’t read **Proven**, see [If you can’t prove the domain](https://platform.claude.com/docs/en/manage-claude/oauth-apps/linked-billing/test-and-publish#if-you-cant-prove-the-domain).
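
Before you click **Check**, you can look up the TXT record yourself to see whether the DNS change has reached your resolver. This sketch assumes that the `dig` command is installed, and the function names are hypothetical. Pass in the record name and value exactly as the dialog box gives them.

```python
import shlex
import subprocess


def parse_txt_records(dig_output: str) -> list[str]:
    """Hypothetical helper: turn `dig +short TXT` output into record values."""
    # TXT answers are quoted, so unquoted lines such as CNAME targets are skipped.
    # A long value can be split into several quoted strings, which are rejoined.
    return [
        "".join(shlex.split(line))
        for line in dig_output.splitlines()
        if line.startswith('"')
    ]


def txt_record_visible(record_name: str, expected_value: str) -> bool:
    """Hypothetical helper: does your resolver return the expected value?"""
    # Assumption: `dig` is installed and on the PATH.
    result = subprocess.run(
        ["dig", "+short", "TXT", record_name],
        capture_output=True,
        text=True,
        check=True,
    )
    return expected_value in parse_txt_records(result.stdout)
```

A match means only that your resolver sees the record. The domain is proven only when the Console reads **Proven**.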

After you submit, the app’s status is **In review**. During the review and after a **Not approved** result, your test users keep their connections, and you can still add and remove test users. When the review ends, the app’s page displays the result, and Anthropic usually emails it to the person who published the app:

* **Approved:** The app is live, and its status on the OAuth apps page reads **Active**. **Who can link** reads **Any Claude user**, the Console hides the **Test users** list, and test users’ connections stay.
* **Not approved:** You can’t publish the app again yourself: see [If the app isn’t approved](https://platform.claude.com/docs/en/manage-claude/oauth-apps/linked-billing/test-and-publish#if-the-app-isnt-approved).

With invoiced billing, Anthropic doesn’t review your app: see [If your organization has invoiced billing](https://platform.claude.com/docs/en/manage-claude/oauth-apps/linked-billing/test-and-publish#with-invoiced-billing).

## Change a live app

<Warning>
  Changing a live app’s name, logo, homepage, or redirect URIs limits new connections to test users until Anthropic approves the change.
</Warning>

Until Anthropic approves the change:

* Customers who already linked stay linked, and the requests that you bill to them keep working.
* A customer who unlinks can link again only through a person on the **Test users** list.
* A change to a cap follows [Caps while testing](https://platform.claude.com/docs/en/manage-claude/oauth-apps/linked-billing/test-and-publish#caps-while-testing).

If Anthropic rejects the change, the limit stays: see [If the app isn’t approved](https://platform.claude.com/docs/en/manage-claude/oauth-apps/linked-billing/test-and-publish#if-the-app-isnt-approved). For the rest of the rules, see [While a change is in review or not approved](https://platform.claude.com/docs/en/manage-claude/oauth-apps/linked-billing/test-and-publish#while-a-change-is-in-review).

A change takes effect as soon as the Console saves it, so customers see it before the review ends. Changes to the app’s permissions or client authentication don’t start a review, and with [invoiced billing](https://platform.claude.com/docs/en/manage-claude/oauth-apps/linked-billing/test-and-publish#with-invoiced-billing), no change does.
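
To plan a release, it can help to check whether an edit to a live app starts a review. The following sketch encodes these rules. The field names and `starts_review` are hypothetical labels, not API fields.

```python
# Hypothetical labels for the settings whose changes Anthropic reviews.
REVIEWED_FIELDS = frozenset({"name", "logo", "homepage", "redirect_uris"})


def starts_review(changed_fields: set[str], invoiced_billing: bool) -> bool:
    """Hypothetical helper: does this change to a live app start a review?"""
    if invoiced_billing:
        # With invoiced billing, no change starts a review.
        return False
    # Permissions and client authentication aren't in the set, so they don't count.
    return bool(REVIEWED_FIELDS & changed_fields)
```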

To change the name, homepage, or redirect URIs:

1. Change the app on its **Appearance** tab (name and homepage) or its **Settings** tab (redirect URIs).
2. Click **Save changes**. A dialog box opens before anything is saved.
3. If the dialog box displays **Prove your domain**, prove each domain that it names, one at a time. For each, add its DNS TXT record, click **Check**, and when it reads **Proven**, click **Next domain** or **Continue**. For which domains it names, see [Domain rules](https://platform.claude.com/docs/en/manage-claude/oauth-apps/linked-billing/test-and-publish#domain-rules).
4. Click **Save and send**, which saves the change and sends it to review.

To change the logo, upload or remove it on the **Appearance** tab, then click **Send to review** in the dialog box that opens. If you cancel, the logo doesn’t change.

While Anthropic reviews the change, the app’s status reads **In review**. When the review ends, Anthropic usually emails the result to the person who saved the change.

## Change an app in testing or in review

Follow this section while the app’s status is **Testing**, **In review**, or **Not approved**. That includes a live app whose change is in review. Change the app on its **Appearance** tab (name, logo, and homepage) or its **Settings** tab (redirect URIs), then click **Save changes**. A logo change saves when you upload or remove the logo.

No dialog box asks you to confirm, and the status doesn’t change. If you change the app during a review, Anthropic reviews the edited app instead of the version you submitted.

The Console checks an app in testing for proven domains only when you publish. While the status is **In review**, the homepage and every redirect URI that isn’t local must already be on proven domains of your organization. Otherwise, the Console refuses the change and doesn’t ask you to prove a domain. To move to a domain that isn’t proven, wait until the review ends.

## Delete the app

<Warning>
  Deleting an app unlinks every customer and can’t be undone.
</Warning>

After you delete the app, requests that bill a customer are refused, every OAuth token is revoked, and the client ID stops working. Anthropic doesn’t email your customers, so tell them first. To delete the app:

1. On the app’s **Settings** tab, save or discard any unsaved changes.
2. Under **Danger zone**, click **Delete app** and confirm with **Delete app**. The app’s row menu on the [OAuth apps](https://platform.claude.com/customers/oauth-apps) page also has **Delete**.

To offer Linked billing again, create a new app, and have each customer link it. The new app starts in testing with a new client ID, and customers’ spend caps don’t carry over.

## Rules and special cases

The rest of this page covers the rules behind publishing and changing an app, and special cases such as a domain that you can’t prove.

### Domain rules

A domain is a hostname without a leading `www.`, so a homepage at `https://www.example.com` has the domain `example.com`. Your app’s domain is the domain of its homepage. A proven domain covers itself and its subdomains, and it stays proven.

* **Local redirect URIs:** Redirect URIs on `localhost`, `127.0.0.1`, or `[::1]` don’t have to be on the homepage’s domain.
* **Sibling subdomains:** A homepage on `app.example.com` doesn’t cover a redirect URI on `auth.example.com`. Put the homepage on `example.com` to cover both.
* **Domains your organization has already proven:** If they cover the homepage and every redirect URI that isn’t local, publishing skips **Prove your domain**. The redirect URIs then don’t have to be on the homepage’s domain.
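
The rules above can be sketched as a check to run before you publish. This is an approximation of the documented rules, not the Console’s implementation, and all function names and return values are hypothetical.

```python
from urllib.parse import urlsplit

# urlsplit returns the IPv6 loopback host without brackets.
LOCAL_HOSTS = {"localhost", "127.0.0.1", "::1"}


def domain_of(url: str) -> str:
    """Hypothetical helper: the hostname without a leading "www."."""
    return (urlsplit(url).hostname or "").removeprefix("www.")


def covers(domain: str, host: str) -> bool:
    """Hypothetical helper: a domain covers itself and its subdomains."""
    return host == domain or host.endswith("." + domain)


def publish_check(homepage: str, redirect_uris: list[str], proven: set[str]) -> str:
    """Hypothetical helper: predict what publishing needs for these domains."""
    home = domain_of(homepage)
    remote = [d for d in map(domain_of, redirect_uris) if d not in LOCAL_HOSTS]

    # Proven domains cover everything, so the proof step is skipped.
    if all(any(covers(p, d) for p in proven) for d in [home, *remote]):
        return "skip_proof"
    # Otherwise, each remote redirect URI must be on the homepage's domain.
    if all(covers(home, d) for d in remote):
        return "prove_homepage_domain"
    return "fix_redirect_uris"
```

The `"." + domain` comparison keeps `example.com` from matching an unrelated host such as `notexample.com`.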

When you change a live app, the Console asks you to prove a domain only if you changed the homepage or a redirect URI. It then checks every domain of the app, changed or not, and names each one that no proven domain of your organization covers. After such a change, redirect URIs can be on domains other than the homepage’s, if your organization proves each one. The Console doesn’t check local redirect URIs, but changing one still sends the app to review.
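
To prepare DNS records before you edit a live app, you can estimate which domains the Console names. This sketch follows the rule as described here, with hypothetical function and field names. The dialog box in the Console is the source of truth.

```python
from urllib.parse import urlsplit

LOCAL_HOSTS = {"localhost", "127.0.0.1", "::1"}


def domains_to_prove(
    changed_fields: set[str],
    homepage: str,
    redirect_uris: list[str],
    proven: set[str],
) -> list[str]:
    """Hypothetical helper: domains that no proven domain covers."""
    # Only a change to the homepage or a redirect URI triggers the check.
    if not changed_fields & {"homepage", "redirect_uris"}:
        return []

    # Every domain of the app is checked, changed or not, except local ones.
    domains = {
        (urlsplit(url).hostname or "").removeprefix("www.")
        for url in [homepage, *redirect_uris]
    } - LOCAL_HOSTS

    return sorted(
        d for d in domains
        if not any(d == p or d.endswith("." + p) for p in proven)
    )
```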

### If you can’t prove the domain

* **The domain still reads Not proven:** The DNS change hasn’t taken effect. Close the dialog box and come back later. If you were publishing, click **Publish app** again. If you were changing a live app, make the same edit again: the Console gives you the same record until it expires.
* **Check says that the record has expired:** A record works for 30 days from when the Console first displays it. Click **Get a new record** and add the new record.
* **The dialog box displays a message in place of a record:** The message might say, for example, that your organization already has 20 domain names. You can’t continue until that’s resolved. For help, contact [Anthropic support](https://support.claude.com/en/articles/9015913-how-to-get-support).
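
A record works for 30 days and a DNS change can take up to 48 hours, so the latest safe time to add a record is about 28 days after the Console first displays it. This sketch assumes that **Check** has to succeed before the record expires, and `record_deadlines` is a hypothetical name.

```python
from datetime import datetime, timedelta

RECORD_LIFETIME = timedelta(days=30)
MAX_DNS_DELAY = timedelta(hours=48)


def record_deadlines(first_displayed: datetime) -> tuple[datetime, datetime]:
    """Hypothetical helper: return (add the record by, record expires at)."""
    expires_at = first_displayed + RECORD_LIFETIME
    # Assumption: the DNS change must take effect before the record expires.
    return expires_at - MAX_DNS_DELAY, expires_at
```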

### If the app isn’t approved

You can’t publish the app again yourself, and a change doesn’t start a new review. To ask for another review, contact [Anthropic support](https://support.claude.com/en/articles/9015913-how-to-get-support). After a rejected change to a live app, the change stays in effect, and new connections stay limited to your test users.

### While a change is in review or not approved

From when you send a live app’s change to review until Anthropic approves it:

* **New connections:** **Who can link** goes back to **Test users only**. The Console displays the **Test users** list again with the people who were on it before.
* **Test users:** You can add and remove people.
* **Caps already set:** A linked organization keeps its cap setting, even above $50 USD or with no cap.

When the review ends, one of these happens:

* **Approved:** The app is live again. Any eligible customer can link, the Console hides the **Test users** list, and the testing cap rules stop.
* **Not approved:** The status changes to **Not approved**, and these rules still apply.

### Caps while testing

A customer’s spend cap for your app limits what you can bill them each month. The approval page calls it a monthly spend limit. These rules apply to the person who links and to the customer’s Admin and Billing members in the Console:

| Cap setting | While the app is in testing, in review, or not approved | While it’s live |
| ----- | ----- | ----- |
| A spend cap on the approval page | Required, $50 USD or less | Optional |
| The amount field on the approval page | Starts at $50 USD | Starts empty |
| **Continue without a limit** | Not offered | Offered |
| Removing the cap in the Console | Not possible | Possible |
| The largest cap a customer can set | $50 USD | No practical maximum |

Once the app is live, a cap that a customer saved while it was in testing stays in place. The customer can then raise or remove it. For the other rules on caps, see [Spend caps in What your customers see](https://platform.claude.com/docs/en/manage-claude/oauth-apps/linked-billing/what-your-customers-see#spend-caps).
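
The rules for setting a cap can be sketched as follows, with `None` standing for no cap. `can_set_cap` is a hypothetical name, and the sketch doesn’t model any minimum amount. It applies only to a cap that someone sets or changes, because caps that are already set stay in place.

```python
from decimal import Decimal
from typing import Optional

TESTING_MAX_USD = Decimal("50")


def can_set_cap(cap_usd: Optional[Decimal], app_is_live: bool) -> bool:
    """Hypothetical helper: can the customer save this monthly spend cap?"""
    if app_is_live:
        # A cap is optional and has no practical maximum.
        return True
    # In testing, in review, or not approved: required, $50 USD or less.
    return cap_usd is not None and cap_usd <= TESTING_MAX_USD
```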

### If your organization has invoiced billing

With invoiced billing, Anthropic invoices your organization for its API usage, and your organization doesn’t buy prepaid credits. Your app still starts in testing, and the rules for test users and caps still apply. After that, three things differ:

* To publish, click **Publish app** and then click **Publish app** in the dialog box. Anthropic doesn’t review the app, so it’s live as soon as you publish it.
* You don’t prove a domain, the app doesn’t need a homepage to publish, and the domain rule for redirect URIs doesn’t apply. You still have to set up client authentication first.
* A change to the live app saves when you click **Save changes** or when you upload or remove a logo. No domain check, confirmation, or review follows.
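
The difference in what you need before publishing can be summarized in a short sketch. The function and parameter names are hypothetical, and the sketch leaves out steps such as accepting terms.

```python
def missing_before_publish(
    invoiced_billing: bool,
    has_client_auth: bool,
    has_homepage: bool,
    domain_proven: bool,
    redirect_uris_follow_domain_rules: bool,
) -> list[str]:
    """Hypothetical helper: list the requirements that aren't met yet."""
    # Client authentication is required with either type of billing.
    checks = {"client authentication": has_client_auth}
    if not invoiced_billing:
        # These requirements don't apply with invoiced billing.
        checks["homepage"] = has_homepage
        checks["proven domain"] = domain_proven
        checks["redirect URIs"] = redirect_uris_follow_domain_rules
    return [name for name, is_met in checks.items() if not is_met]
```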

## Next steps

<CardGroup cols={2}>
  <Card title="Manage linked customers" icon="list" href="https://platform.claude.com/docs/en/manage-claude/oauth-apps/linked-billing/manage-customers">
    See usage, check whether a customer is linked, and unlink or link them again
  </Card>

  <Card title="Use a separate credential for each customer" icon="lock" href="https://platform.claude.com/docs/en/manage-claude/oauth-apps/linked-billing/credential-for-each-customer">
    Limit a credential to one customer, for single-tenant products and sandboxes
  </Card>
</CardGroup>