---
title: Use a separate credential for each customer
url: https://platform.claude.com/docs/en/manage-claude/oauth-apps/linked-billing/credential-for-each-customer
description: Call Claude with each customer's own OAuth access token, so that code you don't fully control can bill only that customer.
---

<Warning>
  Claude Platform OAuth is a Beta Service: prerelease software provided under your agreement with Anthropic, such as the [Commercial Terms of Service](https://www.anthropic.com/legal/commercial-terms), and the [Service Specific Terms](https://www.anthropic.com/legal/service-specific-terms). Endpoints, parameters, and behavior can change during the beta. It might not be suitable for production use.
</Warning>

Each customer you link with [Linked billing](https://platform.claude.com/docs/en/manage-claude/oauth-apps/linked-billing) comes with their own credential: an OAuth access token that can bill only that customer. Use it when code that you don’t fully control calls Claude for one customer, for example in an agent’s sandbox or a single-tenant deployment. A bug or a leak in that code can then bill only that customer.

If every request that bills a customer comes from your own back end, you don’t need these credentials. [Bill customers as your operator service account](https://platform.claude.com/docs/en/manage-claude/oauth-apps/linked-billing/link-and-bill-a-customer#bill-a-request), and skip this page.

## Before you begin

* **The customer’s OAuth tokens and connection ID:** The code exchange returned them when you [linked the customer](https://platform.claude.com/docs/en/manage-claude/oauth-apps/linked-billing/link-and-bill-a-customer#save-the-connection-and-its-tokens). A connection is the record that ties the customer’s Claude organization to one of your [user profiles](https://platform.claude.com/docs/en/manage-claude/user-profiles).
* **A refresh token:** You get one when [**Offline access**](https://platform.claude.com/docs/en/manage-claude/oauth-apps/linked-billing/set-up-your-app#choose-whether-to-get-refresh-tokens) is on for your app and the customer approved `billing:attribution offline_access`. A customer who approved without `offline_access` gets a refresh token by [approving again](https://platform.claude.com/docs/en/manage-claude/oauth-apps/linked-billing/link-and-bill-a-customer#if-a-customer-approves-again), which replaces their connection without an unlink.
* **A client assertion, for the refresh samples:** This is a JWT from your identity provider for your app’s **Expected audience**, set up as your app’s [client authentication](https://platform.claude.com/docs/en/manage-claude/oauth-apps/linked-billing/set-up-your-app#set-up-client-authentication). The cURL sample reads it from the `CLIENT_ASSERTION` shell variable. The other samples read it from the file that the `CLIENT_ASSERTION_FILE` environment variable names.

## Keep the OAuth tokens secret

Store each customer’s access token, refresh token, and their expiry times in a secret store that only the refreshing service can read. Anyone who holds an access token can bill that customer until the token expires. If a token leaks, [unlink the customer](https://platform.claude.com/docs/en/manage-claude/oauth-apps/linked-billing/manage-customers#unlink-a-customer) first, then link them again. If you lose a refresh token, [link the customer again](https://platform.claude.com/docs/en/manage-claude/oauth-apps/linked-billing/manage-customers#link-a-customer-again).
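
Tokens often leak through logs. As a minimal sketch, the record that your service reads from the secret store can leave both tokens out of its printed form. The class and field names here are assumptions for illustration, not a format that Anthropic defines:

```python
from dataclasses import dataclass, field


@dataclass(frozen=True)
class CustomerTokens:
    """Hypothetical record for one customer. The field names are assumptions."""

    connection_id: str
    # repr=False leaves the value out of repr(), so printing the record hides it
    access_token: str = field(repr=False)
    refresh_token: str = field(repr=False)
    access_expires_at: int  # Unix seconds
    refresh_expires_at: int  # Unix seconds
```

This covers only the printed form. `dataclasses.asdict()` and direct attribute access still return the tokens, so it doesn’t replace the secret store’s access control.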

## Call Claude with a customer’s access token

Send the customer’s access token in place of your operator service account’s credential:

* **In the Anthropic SDK:** Pass the customer’s access token as the client’s authentication token when you build the client.
* **In the `ant` CLI:** Set `ANTHROPIC_AUTH_TOKEN` to the token for the command.
* **In an HTTP request:** Send it as a bearer token in the `Authorization` header. Don’t send an `x-api-key` header.

<Warning>
  Unset `ANTHROPIC_API_KEY` wherever you use a customer’s access token: some clients send the key instead, and Anthropic can bill you.
</Warning>

The clients that can send the key instead are the `ant` CLI and an SDK client that reads the token from `ANTHROPIC_AUTH_TOKEN`. For the reason and a guard against it, see [If an API key can reach the process](https://platform.claude.com/docs/en/manage-claude/oauth-apps/linked-billing/credential-for-each-customer#if-an-api-key-can-reach-the-process).

If your lookup finds no token for the customer, stop before you build the client. Given a null token, the SDK might fall back to your own credential and bill you.

<CodeGroup>
  ```bash cURL
  curl https://api.anthropic.com/v1/messages \
    -H "authorization: Bearer $CUSTOMER_ACCESS_TOKEN" \
    -H "anthropic-version: 2026-10-21" \
    -H "content-type: application/json" \
    -d '{
      "model": "claude-opus-5-6",
      "max_tokens": 1024,
      "messages": [{"role": "user", "content": "Hello, Claude"}]
    }'
  ```

  ```bash CLI
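  # env -u removes the API key for this command, so the CLI can't send it instead
  env -u ANTHROPIC_API_KEY ANTHROPIC_AUTH_TOKEN="$CUSTOMER_ACCESS_TOKEN" ant messages create \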
    --model claude-opus-5-6 \
    --max-tokens 1024 \
    --message '{role: user, content: "Hello, Claude"}'
  ```

  ```python Python
  import anthropic

  client = anthropic.Anthropic(auth_token=customer_access_token)

  message = client.messages.create(
      model="claude-opus-5-6",
      max_tokens=1024,
      messages=[{"role": "user", "content": "Hello, Claude"}],
  )

  for block in message.content:
      if block.type == "text":
          print(block.text)
  ```

  ```typescript TypeScript
  import Anthropic from "@anthropic-ai/sdk";

  const client = new Anthropic({ authToken: customerAccessToken });

  const message = await client.messages.create({
    model: "claude-opus-5-6",
    max_tokens: 1024,
    messages: [{ role: "user", content: "Hello, Claude" }]
  });

  for (const block of message.content) {
    if (block.type === "text") {
      console.log(block.text);
    }
  }
  ```

  ```csharp C#
  using Anthropic;
  using Anthropic.Models.Messages;

  AnthropicClient client = new() { AuthToken = customerAccessToken };

  var message = await client.Messages.Create(
      new MessageCreateParams
      {
          Model = Model.ClaudeOpus5_6,
          MaxTokens = 1024,
          Messages = [new UserMessageParam { Content = "Hello, Claude" }],
      }
  );

  foreach (var block in message.Content)
  {
      if (block.TryPickText(out var textBlock))
      {
          Console.WriteLine(textBlock.Text);
      }
  }
  ```

  ```go Go
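  import (
  	"context"
  	"fmt"
  	"log"

  	"github.com/anthropics/anthropic-sdk-go/v2"
  	"github.com/anthropics/anthropic-sdk-go/v2/option"
  )

  // callClaude is an example wrapper that sends one request as the customer
  func callClaude(customerAccessToken string) {
  	client := anthropic.NewClient(option.WithAuthToken(customerAccessToken))

  	message, err := client.Messages.New(context.Background(), anthropic.MessageNewParams{
  		Model:     anthropic.ModelClaudeOpus5_6,
  		MaxTokens: 1024,
  		Messages: []anthropic.MessageParam{
  			anthropic.NewUserMessage(anthropic.NewTextBlock("Hello, Claude")),
  		},
  	})
  	if err != nil {
  		log.Fatal(err)
  	}

  	for _, block := range message.Content {
  		if textBlock, ok := block.AsAny().(anthropic.TextBlock); ok {
  			fmt.Println(textBlock.Text)
  		}
  	}
  }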
  ```

  ```java Java
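  import com.anthropic.client.AnthropicClient;
  import com.anthropic.client.okhttp.AnthropicOkHttpClient;
  import com.anthropic.models.messages.MessageCreateParams;
  import com.anthropic.models.messages.Model;

  AnthropicClient client = AnthropicOkHttpClient.builder()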
      .authToken(customerAccessToken)
      .build();
  // ...

  var params = MessageCreateParams.builder()
      .model(Model.CLAUDE_OPUS_5_6)
      .maxTokens(1024)
      .addUserMessage("Hello, Claude")
      .build();
  var message = client.messages().create(params);

  for (var block : message.content()) {
      block.text().ifPresent(textBlock -> IO.println(textBlock.text()));
  }
  ```

  ```php PHP
  use Anthropic\Client;
  use Anthropic\Messages\Model;

  $client = new Client(authToken: $customerAccessToken);

  $message = $client->messages->create(
      maxTokens: 1024,
      messages: [['role' => 'user', 'content' => 'Hello, Claude']],
      model: Model::CLAUDE_OPUS_5_6,
  );

  foreach ($message->content as $block) {
      if ($block instanceof \Anthropic\Messages\TextBlock) {
          echo $block->text, PHP_EOL;
      }
  }
  ```

  ```ruby Ruby
  require "anthropic"

  client = Anthropic::Client.new(auth_token: customer_access_token)

  message = client.messages.create(
    model: Anthropic::Model::CLAUDE_OPUS_5_6,
    max_tokens: 1024,
    messages: [{ role: "user", content: "Hello, Claude" }]
  )

  message.content.each do |block|
    puts(block.text) if block.is_a?(Anthropic::Models::TextBlock)
  end
  ```

  ```rust Rust
  let client = ClientBuilder::from_env()
      .auth_token(customer_access_token)
      .build()?;

  let question = MessageParam::user("Hello, Claude");
  let params = MessageCreateParams::builder()
      .model(Model::ClaudeOpus5_6)
      .max_tokens(1024)
      .messages([question])
      .build();
  let message = client.messages().create(params).await?;
  println!("{}", message.text());
  ```
</CodeGroup>
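
The samples assume that the token is already in hand and isn’t empty. One way to enforce that, and to keep an API key away from a child process such as the `ant` CLI, is a small check before each call. This is a sketch: the function names are hypothetical, and `store` stands in for your own token lookup.

```python
import os
from typing import Mapping, Optional


class MissingTokenError(Exception):
    """Raised when the lookup has no access token for the customer."""


def token_for(customer_id: str, store: Mapping[str, Optional[str]]) -> str:
    # Assumption: store maps a customer ID to that customer's access token
    token = store.get(customer_id)
    if not token:
        # Stop here, before a client is built with a null or empty token
        raise MissingTokenError(f"No access token for {customer_id}")
    return token


def child_env(token: str, base: Optional[Mapping[str, str]] = None) -> dict:
    """Build an environment that carries the token and no API key."""
    env = dict(os.environ if base is None else base)  # copy, so the parent is unchanged
    env.pop("ANTHROPIC_API_KEY", None)
    env["ANTHROPIC_AUTH_TOKEN"] = token
    return env
```

Pass the result of `child_env` as the `env` argument of `subprocess.run`, or pass the result of `token_for` as the SDK client’s authentication token.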

A customer’s access token works on these endpoints only:

* `/v1/messages` and `/v1/chat/completions`
* `/v1/messages/count_tokens`
* the Models endpoints

On `/v1/messages` and `/v1/chat/completions`, the access token alone bills the customer. You don’t need the `anthropic-user-profile-id` header or [`billing_policy`](https://platform.claude.com/docs/en/manage-claude/oauth-apps/linked-billing/link-and-bill-a-customer#bill-a-request).

Use your operator service account for requests to any other endpoint and for every request that you pay for. That includes requests that use billable code execution, which [can’t bill a customer](https://platform.claude.com/docs/en/manage-claude/oauth-apps/linked-billing#if-you-use-code-execution).
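
These rules can be sketched as one decision for each request. The function and its return values are hypothetical, and the sketch assumes that the Models endpoints are `/v1/models` and the paths under it:

```python
CUSTOMER_TOKEN_PATHS = {
    "/v1/messages",
    "/v1/chat/completions",
    "/v1/messages/count_tokens",
}


def token_can_call(path: str) -> bool:
    # Assumption: the Models endpoints are /v1/models and the paths under it
    is_models = path == "/v1/models" or path.startswith("/v1/models/")
    return path in CUSTOMER_TOKEN_PATHS or is_models


def credential_for(
    path: str, *, for_customer: bool, billable_code_execution: bool = False
) -> str:
    """Hypothetical helper: name the credential to send with a request."""
    if for_customer and not billable_code_execution and token_can_call(path):
        return "customer_access_token"
    return "operator_service_account"
```

The match is on exact paths, so a path that only starts with `/v1/messages` doesn’t get the customer’s token.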

Requests with the token run in the workspace that you set as your app’s default. Archiving that workspace revokes every token in it: see [If you move to another workspace](https://platform.claude.com/docs/en/manage-claude/oauth-apps/linked-billing/set-up-your-app#if-you-move-to-another-workspace). If a request with the token is refused, see [Linked billing errors](https://platform.claude.com/docs/en/manage-claude/oauth-apps/linked-billing/errors).

## Refresh the OAuth tokens

A customer’s access token lasts at most 1 hour. Before it expires, send the customer’s refresh token to the token endpoint for a new pair of tokens. Each refresh token works once, apart from a single repeat within 30 seconds to recover an answer that you lost.

<Warning>
  A refresh token sent again more than 30 seconds after its first use ends the customer’s connection, and you have to link them again.
</Warning>

To make sure that you never send a used token late:

* Turn off automatic retries for the refresh request in your HTTP client and in any proxy.
* Refresh each customer’s OAuth tokens from one service, one refresh at a time for each customer. If the service has replicas, give them a shared lock. Hold it from reading a customer’s stored tokens until the new ones are stored.
* Store the new refresh token before you use the new access token.
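
The locking and the order of steps can be sketched for a single process. The class is hypothetical, `store` stands in for your secret store, and `send_refresh` stands in for the call to the token endpoint. The sketch leaves out failure handling:

```python
import threading
from collections import defaultdict
from typing import Callable


class Refresher:
    """Hypothetical single-process refresher: one refresh at a time per customer."""

    def __init__(self, store: dict, send_refresh: Callable[[str], dict]):
        self._store = store  # assumption: customer ID -> stored tokens
        self._send_refresh = send_refresh  # assumption: sends once, never retries
        self._locks = defaultdict(threading.Lock)
        self._locks_guard = threading.Lock()

    def _lock_for(self, customer_id: str):
        # The guard keeps two threads from creating two locks for one customer
        with self._locks_guard:
            return self._locks[customer_id]

    def refresh(self, customer_id: str) -> str:
        with self._lock_for(customer_id):
            # Read inside the lock, so a waiting thread sees the newest token
            current = self._store[customer_id]
            tokens = self._send_refresh(current["refresh_token"])
            # Store the new pair before the caller gets the access token
            self._store[customer_id] = {
                "access_token": tokens["access_token"],
                "refresh_token": tokens["refresh_token"],
            }
            return tokens["access_token"]
```

A `threading.Lock` covers one process only. Replicas need a lock that they all share, held over the same read, send, and store.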

The request is a `refresh_token` grant to `auth.claude.com`. It carries the refresh token and your app’s [client authentication](https://platform.claude.com/docs/en/manage-claude/oauth-apps/linked-billing/set-up-your-app#set-up-client-authentication): `client_id` and a client assertion. No SDK covers `auth.claude.com`, so the samples call it over HTTP. They show the plain call and don’t recover from a failed refresh:

<CodeGroup exclude="shell:CLI">
  ```bash cURL
  curl https://auth.claude.com/v1/oauth/token \
    -H "content-type: application/json" \
    -d @- <<JSON
  {
    "grant_type": "refresh_token",
    "refresh_token": "$CUSTOMER_REFRESH_TOKEN",
    "client_id": "clid_01ABcDeFgHiJkLmNoPqRsTuV",
    "client_assertion_type": "urn:ietf:params:oauth:client-assertion-type:jwt-bearer",
    "client_assertion": "$CLIENT_ASSERTION"
  }
  JSON
  ```

  <CodeGroupItem language="CLI">
    The `ant` CLI has no command for `auth.claude.com`. Send the refresh with cURL or in your application’s language.
  </CodeGroupItem>

  ```python Python
  import os
  from pathlib import Path

  import httpx2  # comes with the Anthropic SDK


  def refresh_tokens(refresh_token: str) -> dict:
      assertion_file = Path(os.environ["CLIENT_ASSERTION_FILE"])

      response = httpx2.post(
          "https://auth.claude.com/v1/oauth/token",
          json={
              "grant_type": "refresh_token",
              "refresh_token": refresh_token,
              "client_id": "clid_01ABcDeFgHiJkLmNoPqRsTuV",
              "client_assertion_type": "urn:ietf:params:oauth:client-assertion-type:jwt-bearer",
              "client_assertion": assertion_file.read_text().strip(),
          },
          timeout=10,
      )
      if not response.is_success:
          raise RuntimeError(f"Refresh failed: {response.status_code} {response.text}")
      return response.json()  # the new access_token and refresh_token
  ```

  ```typescript TypeScript
  import { readFile } from "node:fs/promises";

  async function refreshTokens(refreshToken: string) {
    const jwt = await readFile(process.env.CLIENT_ASSERTION_FILE!, "utf8");

    const response = await fetch("https://auth.claude.com/v1/oauth/token", {
      method: "POST",
      redirect: "error",
      signal: AbortSignal.timeout(10_000),
      headers: { "content-type": "application/json" },
      body: JSON.stringify({
        grant_type: "refresh_token",
        refresh_token: refreshToken,
        client_id: "clid_01ABcDeFgHiJkLmNoPqRsTuV",
        client_assertion_type: "urn:ietf:params:oauth:client-assertion-type:jwt-bearer",
        client_assertion: jwt.trim()
      })
    });
    if (!response.ok) {
      throw new Error(`Refresh failed: ${response.status} ${await response.text()}`);
    }
    return response.json(); // the new access_token and refresh_token
  }
  ```

  ```csharp C#
  using System.Net.Http.Json;
  using System.Text.Json;

  using var http = new HttpClient { Timeout = TimeSpan.FromSeconds(10) };

  async Task<JsonElement> RefreshTokens(string refreshToken)
  {
      var assertionFile = Environment.GetEnvironmentVariable("CLIENT_ASSERTION_FILE")!;
      var jwt = await File.ReadAllTextAsync(assertionFile);

      using var response = await http.PostAsJsonAsync(
          "https://auth.claude.com/v1/oauth/token",
          new Dictionary<string, string>
          {
              ["grant_type"] = "refresh_token",
              ["refresh_token"] = refreshToken,
              ["client_id"] = "clid_01ABcDeFgHiJkLmNoPqRsTuV",
              ["client_assertion_type"] = "urn:ietf:params:oauth:client-assertion-type:jwt-bearer",
              ["client_assertion"] = jwt.Trim(),
          }
      );
      if (!response.IsSuccessStatusCode)
      {
          var details = await response.Content.ReadAsStringAsync();
          throw new HttpRequestException($"Refresh failed: {(int)response.StatusCode} {details}");
      }

      // The new access_token and refresh_token
      return await response.Content.ReadFromJsonAsync<JsonElement>();
  }
  ```

  ```go Go
  import (
  	"bytes"
  	"encoding/json"
  	"fmt"
  	"io"
  	"net/http"
  	"os"
  	"strings"
  	"time"
  )

  var httpClient = &http.Client{Timeout: 10 * time.Second}

  func refreshTokens(refreshToken string) (map[string]any, error) {
  	jwt, err := os.ReadFile(os.Getenv("CLIENT_ASSERTION_FILE"))
  	if err != nil {
  		return nil, err
  	}

  	body, err := json.Marshal(map[string]string{
  		"grant_type":            "refresh_token",
  		"refresh_token":         refreshToken,
  		"client_id":             "clid_01ABcDeFgHiJkLmNoPqRsTuV",
  		"client_assertion_type": "urn:ietf:params:oauth:client-assertion-type:jwt-bearer",
  		"client_assertion":      strings.TrimSpace(string(jwt)),
  	})
  	if err != nil {
  		return nil, err
  	}

  	endpoint := "https://auth.claude.com/v1/oauth/token"
  	response, err := httpClient.Post(endpoint, "application/json", bytes.NewReader(body))
  	if err != nil {
  		return nil, err
  	}
  	defer response.Body.Close()
  	if response.StatusCode/100 != 2 {
  		details, _ := io.ReadAll(response.Body)
  		return nil, fmt.Errorf("refresh failed: %d %s", response.StatusCode, details)
  	}

  	var tokens map[string]any // the new access_token and refresh_token
  	err = json.NewDecoder(response.Body).Decode(&tokens)
  	return tokens, err
  }
  ```

  ```java Java
  import module java.base;
  import module java.net.http;
  import com.fasterxml.jackson.databind.JsonNode;
  import com.fasterxml.jackson.databind.ObjectMapper; // Jackson comes with the Anthropic SDK

  final HttpClient http = HttpClient.newHttpClient();
  final ObjectMapper mapper = new ObjectMapper();

  JsonNode refreshTokens(String refreshToken) throws Exception {
      var jwt = Files.readString(Path.of(System.getenv("CLIENT_ASSERTION_FILE")));

      var body = mapper.createObjectNode()
          .put("grant_type", "refresh_token")
          .put("refresh_token", refreshToken)
          .put("client_id", "clid_01ABcDeFgHiJkLmNoPqRsTuV")
          .put("client_assertion_type", "urn:ietf:params:oauth:client-assertion-type:jwt-bearer")
          .put("client_assertion", jwt.strip());

      var request = HttpRequest.newBuilder(URI.create("https://auth.claude.com/v1/oauth/token"))
          .header("content-type", "application/json")
          .timeout(Duration.ofSeconds(10))
          .POST(HttpRequest.BodyPublishers.ofString(body.toString()))
          .build();
      var response = http.send(request, HttpResponse.BodyHandlers.ofString());
      if (response.statusCode() / 100 != 2) {
          throw new IOException("Refresh failed: " + response.statusCode() + " " + response.body());
      }
      return mapper.readTree(response.body()); // the new access_token and refresh_token
  }
  ```

  ```php PHP
  function refreshTokens(string $refreshToken): mixed
  {
      $jwt = file_get_contents((string) getenv('CLIENT_ASSERTION_FILE'))
          ?: throw new \RuntimeException('Cannot read the client assertion file');

      $body = json_encode([
          'grant_type' => 'refresh_token',
          'refresh_token' => $refreshToken,
          'client_id' => 'clid_01ABcDeFgHiJkLmNoPqRsTuV',
          'client_assertion_type' => 'urn:ietf:params:oauth:client-assertion-type:jwt-bearer',
          'client_assertion' => trim($jwt),
      ], JSON_THROW_ON_ERROR);

      $context = stream_context_create(['http' => [
          'method' => 'POST',
          'header' => 'content-type: application/json',
          'content' => $body,
          'timeout' => 10,
          'follow_location' => 0, // don't follow redirects
          'ignore_errors' => true, // keep the body of an error response
      ]]);
      $response = file_get_contents('https://auth.claude.com/v1/oauth/token', context: $context);
      $status = http_get_last_response_headers()[0] ?? '';
      if ($response === false || !preg_match('{^HTTP/\S+ 2}', $status)) {
          throw new \RuntimeException("Refresh failed: {$status} {$response}");
      }

      // The new access_token and refresh_token
      return json_decode($response, associative: true, flags: JSON_THROW_ON_ERROR);
  }
  ```

  ```ruby Ruby
  require "json"
  require "net/http"

  def refresh_tokens(refresh_token)
    jwt = File.read(ENV.fetch("CLIENT_ASSERTION_FILE"))

    body = {
      grant_type: "refresh_token",
      refresh_token:,
      client_id: "clid_01ABcDeFgHiJkLmNoPqRsTuV",
      client_assertion_type: "urn:ietf:params:oauth:client-assertion-type:jwt-bearer",
      client_assertion: jwt.strip
    }
    response = Net::HTTP.start("auth.claude.com", 443, use_ssl: true, read_timeout: 10) do |http|
      http.post("/v1/oauth/token", body.to_json, "content-type" => "application/json")
    end
    unless response.is_a?(Net::HTTPSuccess)
      raise "Refresh failed: #{response.code} #{response.body}"
    end

    JSON.parse(response.body) # the new access_token and refresh_token
  end
  ```

  ```rust Rust
  // cargo add reqwest --features json
  // cargo add tokio --features fs
  // cargo add anyhow serde_json
  use std::{env, time::Duration};

  use anyhow::{Result, ensure};
  use serde_json::{Value, json};
  use tokio::fs;

  async fn refresh_tokens(refresh_token: &str) -> Result<Value> {
      let assertion = fs::read_to_string(env::var("CLIENT_ASSERTION_FILE")?).await?;

      let request = json!({
          "grant_type": "refresh_token",
          "refresh_token": refresh_token,
          "client_id": "clid_01ABcDeFgHiJkLmNoPqRsTuV",
          "client_assertion_type": "urn:ietf:params:oauth:client-assertion-type:jwt-bearer",
          "client_assertion": assertion.trim(),
      });
      let http = reqwest::Client::builder()
          .redirect(reqwest::redirect::Policy::none())
          .build()?;
      let response = http
          .post("https://auth.claude.com/v1/oauth/token")
          .json(&request)
          .timeout(Duration::from_secs(10))
          .send()
          .await?;
      let status = response.status();
      ensure!(
          status.is_success(),
          "Refresh failed: {status} {}",
          response.text().await?
      );
      Ok(response.json().await?) // the new access_token and refresh_token
  }
  ```
</CodeGroup>

The response holds a new access token and a new refresh token. `expires_in` and `refresh_token_expires_in` give their lifetimes in seconds. The new refresh token replaces the one you sent, and the earlier access token stops working within a few minutes.
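
The lifetimes are relative, so convert them to absolute times before you store them. This sketch counts from when the request was sent, which errs on the early side. The function names and the stored field names are assumptions, and the 10-minute margin is the one that the full refresh sample uses:

```python
def to_record(response: dict, sent_at: float) -> dict:
    """Turn a token response into a record with expiry times in Unix seconds."""
    start = int(sent_at)  # Unix time when the refresh request was sent
    return {
        "access_token": response["access_token"],
        "refresh_token": response["refresh_token"],
        # The *_expires_at names are assumptions for this sketch
        "access_expires_at": start + response["expires_in"],
        "refresh_expires_at": start + response["refresh_token_expires_in"],
    }


def needs_refresh(record: dict, now: float, margin: int = 600) -> bool:
    """True when the access token has less than `margin` seconds left."""
    return record["access_expires_at"] - now < margin
```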

Before you send a token again after a failed refresh, read [what to do if a refresh fails](https://platform.claude.com/docs/en/manage-claude/oauth-apps/linked-billing/credential-for-each-customer#if-a-refresh-fails). Some retries end the connection, and some failures mean that you pause every customer’s refreshes. The [full refresh sample](https://platform.claude.com/docs/en/manage-claude/oauth-apps/linked-billing/credential-for-each-customer#full-refresh-sample) handles those failures.

A refresh token lasts at most 1 year from the code exchange, and a refresh doesn’t extend that. Before it expires, [link the customer again](https://platform.claude.com/docs/en/manage-claude/oauth-apps/linked-billing/manage-customers#link-a-customer-again).

## Run an agent in a sandbox

Before you use this section, read section 4.1(b) of the [Linked Billing Beta Terms](https://www.anthropic.com/legal/linked-billing-terms). If you have a question about it, ask your Anthropic account team.

When an agent works for one customer in a sandbox, follow these rules:

* Give the sandbox only the access token, never the refresh token. Your back end refreshes the tokens and sends each new access token to the sandbox.
* Decide which customer a sandbox serves from the sandbox’s own identity, such as its pod identity. Never decide from a value that the sandbox sends.
* Send a sandbox only the token of the customer it serves.
* Give the sandbox no mounted identity token and no access to a cloud metadata server.

That last rule keeps the sandbox from getting a JWT that matches your app’s client authentication or one of your [federation rules](https://platform.claude.com/docs/en/manage-claude/workload-identity-federation). With such a JWT, code in the sandbox could authenticate as your app or as one of your service accounts.
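
The first three rules can be sketched as the back-end function that picks what to send. All names here are hypothetical. The sketch assumes that your platform has already verified `sandbox_identity` and that your back end recorded the assignment when it created the sandbox:

```python
def token_for_sandbox(sandbox_identity: str, assignments: dict, store: dict) -> dict:
    """Hypothetical helper: return only the access token of the assigned customer.

    sandbox_identity must come from your platform, such as a verified pod identity.
    """
    # Assumption: assignments maps a sandbox identity to a customer ID
    customer_id = assignments.get(sandbox_identity)
    if customer_id is None:
        raise PermissionError(f"Unknown sandbox: {sandbox_identity}")

    record = store[customer_id]
    # Copy named fields only, so the refresh token can't reach the sandbox
    return {
        "access_token": record["access_token"],
        "expires_at": record["access_expires_at"],
    }
```

The function has no customer ID parameter, so a value that the sandbox sends has no way to select a customer.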

The Anthropic SDK, Claude Code, and the [Claude Agent SDK](https://code.claude.com/docs/en/agent-sdk/overview) can read the access token from a credentials file in a configuration profile. For the file’s format, see [Profile configuration file](https://platform.claude.com/docs/en/manage-claude/wif-reference#profile-configuration-file). To set up the sandbox:

<Steps>
  <Step title="Add a profile">
    In the sandbox, create a configuration directory. Inside it, add a profile at `configs/customer.json` whose authentication type is `user_oauth`. Don’t give the profile a `client_id`: with one, the SDK expects a refresh token in the file and refreshes the token itself.

    <File filename="configs/customer.json">
      ```json
      {
        "version": "1.0",
        "authentication": {
          "type": "user_oauth"
        }
      }
      ```
    </File>
  </Step>

  <Step title="Write the access token">
    Before the agent starts, write the access token to `credentials/customer.json` in the same configuration directory, so that `configs` and `credentials` sit side by side. Write it again right after each refresh. `expires_at` is the token’s expiry time in Unix seconds. For code that writes it safely, see [When you write each new access token to a sandbox](https://platform.claude.com/docs/en/manage-claude/oauth-apps/linked-billing/credential-for-each-customer#when-you-write-each-new-token-to-a-sandbox).

    ```json credentials/customer.json
    {
      "type": "oauth_token",
      "access_token": "sk-ant-oat01-...",
      "expires_at": 1793635200
    }
    ```
  </Step>

  <Step title="Point the client at the profile">
    Set `ANTHROPIC_CONFIG_DIR` to the configuration directory and `ANTHROPIC_PROFILE` to `customer`.
  </Step>

  <Step title="Remove every other credential">
    Unset every other credential in the sandbox, because each can take precedence over the profile. These include:

    * the `ANTHROPIC_API_KEY` and `ANTHROPIC_AUTH_TOKEN` environment variables
    * Claude Code’s `CLAUDE_CODE_OAUTH_TOKEN` environment variable and `apiKeyHelper` setting
  </Step>
</Steps>
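
The steps above can be sketched as one setup function. The file contents and variable names come from the steps. The function names are hypothetical, and the sketch assumes that the agent runs as the same operating system user that writes the files:

```python
import json
import os
import tempfile
from pathlib import Path

OTHER_CREDENTIALS = ("ANTHROPIC_API_KEY", "ANTHROPIC_AUTH_TOKEN", "CLAUDE_CODE_OAUTH_TOKEN")


def write_json(path: Path, data: dict) -> None:
    """Write to a temporary file, then rename it, so a reader never sees half a file."""
    path.parent.mkdir(mode=0o700, parents=True, exist_ok=True)
    # mkstemp creates a file that only the current user can read and write
    descriptor, temp_path = tempfile.mkstemp(dir=path.parent)
    with os.fdopen(descriptor, "w") as file:
        json.dump(data, file)
    os.replace(temp_path, path)


def set_up_sandbox(config_dir: Path, token: str, expires_at: int, base_env: dict) -> dict:
    """Hypothetical helper: write both files and return the agent's environment."""
    write_json(
        config_dir / "configs" / "customer.json",
        {"version": "1.0", "authentication": {"type": "user_oauth"}},  # no client_id
    )
    write_json(
        config_dir / "credentials" / "customer.json",
        {"type": "oauth_token", "access_token": token, "expires_at": expires_at},
    )

    # Drop the other credentials, then point the client at the profile
    env = {name: value for name, value in base_env.items() if name not in OTHER_CREDENTIALS}
    env["ANTHROPIC_CONFIG_DIR"] = str(config_dir)
    env["ANTHROPIC_PROFILE"] = "customer"
    return env
```

`apiKeyHelper` is a Claude Code setting, not an environment variable, so remove it from the sandbox’s settings separately.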

The SDK picks up each new token without a restart: see [When you write each new access token to a sandbox](https://platform.claude.com/docs/en/manage-claude/oauth-apps/linked-billing/credential-for-each-customer#when-you-write-each-new-token-to-a-sandbox).

## Check the result

To confirm that a request billed the customer, see [where a billed request appears](https://platform.claude.com/docs/en/manage-claude/oauth-apps/linked-billing/link-and-bill-a-customer#check-the-result). To confirm that a token is limited to its customer:

* A request with the token that names another of your user profiles gets `400 invalid_request_error`.
* A few minutes after a refresh, a request with the earlier access token gets `401 authentication_error`.
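
Both checks can share one small probe. This sketch assumes that the request names the other user profile in the `anthropic-user-profile-id` header and that an error body carries its type at `error.type`. The function names are hypothetical:

```python
import json
import urllib.error
import urllib.request
from typing import Optional


def build_probe(token: str, profile_id: Optional[str] = None) -> urllib.request.Request:
    headers = {
        "authorization": f"Bearer {token}",
        "anthropic-version": "2026-10-21",
        "content-type": "application/json",
    }
    if profile_id:
        # Assumption: this header is how the request names a user profile
        headers["anthropic-user-profile-id"] = profile_id
    body = {
        "model": "claude-opus-5-6",
        "max_tokens": 1,  # keep the request small in case it isn't refused
        "messages": [{"role": "user", "content": "Hello, Claude"}],
    }
    return urllib.request.Request(
        "https://api.anthropic.com/v1/messages",
        data=json.dumps(body).encode(),
        headers=headers,
        method="POST",
    )


def outcome(request: urllib.request.Request, send=urllib.request.urlopen) -> tuple:
    """Return the status code and the error type, or None if there was no error."""
    try:
        with send(request, timeout=30) as response:
            return response.status, None
    except urllib.error.HTTPError as error:
        # Assumption: the error body has the type at error.type
        return error.code, json.loads(error.read())["error"]["type"]
```

For the first check, expect `outcome(build_probe(token, other_profile_id))` to return `(400, "invalid_request_error")`. For the second, expect `outcome(build_probe(earlier_token))` to return `(401, "authentication_error")`.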

## Decide whether to turn off operator-only authentication

By default, your operator service account can bill any linked customer without the customer’s access token. It names the customer’s user profile and sets `bill_to: "user_profile"` in [`billing_policy`](https://platform.claude.com/docs/en/manage-claude/oauth-apps/linked-billing/link-and-bill-a-customer#bill-a-request). This default is called operator-only authentication, and it keeps working after a customer’s access token expires.

Once every customer’s requests use their own access token, you can turn off operator-only authentication. Then, only a customer’s own access token can bill them, so a bug that names the wrong user profile can’t bill the wrong customer.

Every customer’s requests then depend on refreshes. If you lose a customer’s refresh token, you can’t bill them until they [link again](https://platform.claude.com/docs/en/manage-claude/oauth-apps/linked-billing/manage-customers#link-a-customer-again). Anything that stops refreshes, such as turning off **Offline access** or clearing the [default workspace](https://platform.claude.com/docs/en/manage-claude/oauth-apps/linked-billing/set-up-your-app#default-workspace), makes every customer’s requests fail as their access tokens expire.

The Claude Console checks only that your app has `billing:attribution`, `offline_access`, and a default workspace. Before you turn off operator-only authentication, check these yourself:

* Your store holds a refresh token for every linked customer.
* Your requests with their access tokens work.
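
These checks can be sketched as an audit over your own records. All names are hypothetical: `store` stands in for your secret store, and `request_works` stands in for a test request with the customer’s access token. The sketch also flags refresh tokens that have expired:

```python
from typing import Callable, Iterable


def blockers(
    linked_customers: Iterable[str],
    store: dict,
    now: float,
    request_works: Callable[[str], bool],
) -> dict:
    """Hypothetical audit: map each customer who isn't ready to the reason."""
    problems = {}
    for customer_id in linked_customers:
        record = store.get(customer_id)  # assumption: customer ID -> stored tokens
        if not record or not record.get("refresh_token"):
            problems[customer_id] = "no refresh token"
        elif record["refresh_expires_at"] <= now:
            problems[customer_id] = "refresh token expired"
        elif not request_works(record["access_token"]):
            problems[customer_id] = "request with access token failed"
    return problems
```

Loop over the list of linked customers, not over the store, so that a customer with no stored record shows up. Go ahead only when the result is empty.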

To turn off operator-only authentication:

1. Open the app’s **Client authentication** tab in the Console.
2. Under the operator service account, turn on **Disable operator-only tokenless authentication** and confirm in the dialog box. The setting’s name in the API is `disable_operator_only_auth`.

These rules then apply:

* A request from the service account alone that sets `bill_to: "user_profile"` for a linked customer gets `403 user_profile_not_billable`. The customer still shows as **Linked**, so watch your logs for this error.
* The service account can still manage user profiles and send the requests that you pay for.
* To go back to the default, turn the same setting off.

## Technical details, rules, and special cases

The rest of this page is the detail behind the steps. It covers failed refreshes, a full refresh sample, and how an API key or a refresh affects a running client. A customer who approved only the deprecated scope has no access token of their own: see [If you still use the deprecated scope](https://platform.claude.com/docs/en/manage-claude/oauth-apps/linked-billing/set-up-your-app#if-you-still-use-the-deprecated-scope).

### If a refresh fails

A refresh replaces the refresh token that you sent. What happens when the replaced token arrives again depends on when it arrives:

* **Within 30 seconds, the first time:** It returns a new pair of tokens and revokes the pair that you never received. This lets you repeat a refresh whose answer you lost.
* **Within 30 seconds, the first time, if the token that you sent was under 30 seconds old when it was replaced:** It gets `invalid_grant`, and the connection stays.
* **Within 30 seconds, any later time:** It gets `invalid_grant`, and the connection stays.
* **After 30 seconds:** It gets `invalid_grant` and ends the connection. Every token is revoked, the customer shows as **Unlinked**, and nothing can bill them until they link again.
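
If you test your refresh code against a fake token endpoint, the four cases can be modeled as one function. This is a sketch of the rules in the list, not the server’s code. The names are hypothetical, and it treats exactly 30 seconds as inside the window:

```python
WINDOW = 30  # seconds


def replay_outcome(
    seconds_since_replaced: float, age_when_replaced: float, earlier_repeats: int
) -> tuple:
    """Hypothetical model: return the answer and what happens to the connection."""
    if seconds_since_replaced > WINDOW:
        return "invalid_grant", "ended"  # a late repeat ends the connection
    if earlier_repeats > 0 or age_when_replaced < WINDOW:
        return "invalid_grant", "stays"  # a later repeat, or the token was too new
    return "new tokens", "stays"  # the single repeat that recovers a lost answer
```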

After a failed refresh, what to do depends on whether the refresh token reached `auth.claude.com` and was used:

| What the refresh got | What it means | What to do |
| ----- | ----- | ----- |
| The request couldn’t reach `auth.claude.com`, including a connect timeout | The token wasn’t sent | Send it again later |
| `429` | Nothing was revoked | Wait, then send it again |
| A `503` refusal: a `retry-after` header and `"type": "error"` at the top level of the body | Nothing was revoked | Wait, then send it again |
| Any other `4xx`, except `invalid_grant` | Nothing was revoked | Fix the cause, then send it again |
| Any other `5xx` or a network drop after the request went out | It might have worked | Send it once more, right away |
| No answer in time (a read timeout) | It might still be running | Don’t send it again |
| `invalid_grant` | The token can’t be used now | Stop sending it |

**Wait, then send it again:** Wait at least as long as `retry-after` says. If a `429` has no `retry-after` header, back off before you send it again. A `503` that lacks either mark counts as any other `5xx`.

**Fix the cause, then send it again:**

* `unauthorized_client`: `error_description` usually names the cause, such as a missing default workspace or `offline_access` no longer on your app.
* `invalid_client`: your client assertion failed. Check it against [Client assertion claims](https://platform.claude.com/docs/en/manage-claude/oauth-apps/endpoints-and-parameters#client-assertion-claims).
* `invalid_scope`: the request sent a `scope` parameter, or `billing:attribution` is no longer on your app.
* Any other `4xx`, such as `invalid_request`: correct the request.

If you changed or archived the operator service account, every refresh of a working token gets `unauthorized_client`, and sending again can’t help. See [If you change the service account](https://platform.claude.com/docs/en/manage-claude/oauth-apps/linked-billing/set-up-your-app#if-you-change-the-service-account).

**Send it once more, right away:** `auth.claude.com` must receive the second request within 30 seconds of replacing the token. You can’t see when that was, so count from when you sent the first request, and leave time for the second to arrive. Then:

* If the second request returns new tokens, store them and use only them.
* If it returns anything else, gets no answer, or can’t go out in time, don’t send the token again.
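
A minimal sketch of that second request follows. The names are hypothetical. It assumes that `send` returns the status code and the parsed body, and that it raises `OSError` on a network failure or timeout. The 4-second limit is the one that the full refresh sample uses:

```python
import time
from typing import Callable, Optional


def resend_once(
    send: Callable[[], tuple],
    first_sent_at: float,
    clock: Callable[[], float] = time.monotonic,
    limit: float = 4.0,
) -> Optional[dict]:
    """Return new tokens, or None if the token must not be sent again.

    first_sent_at comes from the same clock, read just before the first request.
    """
    if clock() - first_sent_at > limit:
        return None  # too late to be sure that it arrives within 30 seconds
    try:
        status, body = send()  # assumption: (status code, parsed JSON body)
    except OSError:
        return None  # no answer
    if 200 <= status < 300 and "refresh_token" in body:
        return body
    return None  # any other answer
```

A monotonic clock suits this check because a change to the system time can’t move it backward.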

**Don’t send it again:** After a read timeout or a lost answer that you can’t recover, stop refreshing that customer and [link them again](https://platform.claude.com/docs/en/manage-claude/oauth-apps/linked-billing/manage-customers#link-a-customer-again).

**Stop sending it:** Stop refreshing that customer. `invalid_grant` usually means one of these, and the response doesn’t say which, so check the first two before you link anyone again:

* The customer’s organization is suspended. Don’t unlink the customer, and keep the refresh token: it works again after the suspension ends. To find out, ask [Anthropic support](https://support.claude.com/en/articles/9015913-how-to-get-support) or your Anthropic account team if you have one.
* Every customer’s refresh got `invalid_grant` at the same time. Look for a cause on your side, such as an [archived workspace](https://platform.claude.com/docs/en/manage-claude/oauth-apps/linked-billing/set-up-your-app#if-you-move-to-another-workspace).
* The token expired or was already used, the connection ended, or its workspace was archived. [Link the customer again](https://platform.claude.com/docs/en/manage-claude/oauth-apps/linked-billing/manage-customers#link-a-customer-again).

A lost network connection, a `5xx` response, or a timeout can mean that `auth.claude.com` has a fault. If one of these made you stop refreshing a customer, take these steps so that the fault doesn’t cost you more connections:

1. Pause the refreshes of your other customers.
2. Refresh one customer.
3. Resume the rest only after that refresh returns new tokens. If it gets `invalid_grant`, try another customer. After anything else, keep the rest paused and follow the table.
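
The steps above can be sketched for a single process. `refreshes_allowed`, `recover_from_fault()`, and the outcome strings are hypothetical. `refresh` is assumed to send a real refresh request and report what came back.

```python
import threading
from collections.abc import Callable, Iterable

# Hypothetical flag that your schedule checks before each refresh.
# It works inside one process only.
refreshes_allowed = threading.Event()
refreshes_allowed.set()


def recover_from_fault(
    other_connection_ids: Iterable[str],
    refresh: Callable[[str], str],  # hypothetical: "new_tokens", "invalid_grant", or another outcome
) -> bool:
    """Pauses scheduled refreshes, then resumes them only after one refresh succeeds."""
    refreshes_allowed.clear()
    for connection_id in other_connection_ids:
        outcome = refresh(connection_id)
        if outcome == "new_tokens":
            refreshes_allowed.set()
            return True
        if outcome != "invalid_grant":
            return False  # stay paused, and handle this outcome as the table says
    return False  # every customer tried got invalid_grant, so stay paused
```

If `refresh` wraps the full refresh sample, pass `force=True`. Without it, a token that isn’t close to its expiry comes back from storage, and the call never reaches `auth.claude.com`.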

### Full refresh sample

This version of the refresh follows [If a refresh fails](https://platform.claude.com/docs/en/manage-claude/oauth-apps/linked-billing/credential-for-each-customer#if-a-refresh-fails). It adds these safeguards to the plain call:

* It refreshes when the access token has less than 10 minutes left.
* It holds a lock for each customer from reading the stored tokens until the new ones are stored.
* Before the refresh token leaves the process, it marks the stored tokens `on_hold` (typescript, java, php: `onHold`; csharp, go: `OnHold`), so that a crash can’t lead to a second send.
* It waits up to 2 seconds to reach `auth.claude.com` and 10 seconds for an answer.
* It sends a second request only within 4 seconds of the first. That leaves time for the second to arrive within the 30 seconds. Because 4 seconds is shorter than the 10-second wait, a request that timed out is already past the deadline and is never sent again.
* If only the write to your secret store fails, it tries the write again and doesn’t refresh again.

The sample leaves three things to you:

* a lock that all your replicas share, because its own lock doesn’t reach your other replicas
* waiting and sending again after a `429` or a `503` refusal, which it reports as an error
* pausing the refreshes of your other customers after a lost refresh, on every replica
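
For the shared lock, one option is a lease: a row in a database that every replica can reach. This sketch uses SQLite only as a stand-in for that database. The `refresh_locks` table, the function names, and the 120-second lease are assumptions.

```python
import sqlite3

LEASE_SECONDS = 120  # assumption: longer than the slowest refresh, including write retries


def create_lock_table(db: sqlite3.Connection) -> None:
    # Hypothetical table. The primary key allows one holder for each connection.
    db.execute(
        "CREATE TABLE IF NOT EXISTS refresh_locks ("
        "connection_id TEXT PRIMARY KEY, owner TEXT NOT NULL, expires_at REAL NOT NULL)"
    )


def try_acquire(db: sqlite3.Connection, connection_id: str, owner: str, now: float) -> bool:
    """Returns True if this owner now holds the lease."""
    with db:  # one transaction
        # Clear a lease that has expired, for example after a replica crashed.
        db.execute(
            "DELETE FROM refresh_locks WHERE connection_id = ? AND expires_at <= ?",
            (connection_id, now),
        )
        cursor = db.execute(
            "INSERT OR IGNORE INTO refresh_locks VALUES (?, ?, ?)",
            (connection_id, owner, now + LEASE_SECONDS),
        )
    return cursor.rowcount == 1


def release(db: sqlite3.Connection, connection_id: str, owner: str) -> None:
    """Releases the lease only if this owner still holds it."""
    with db:
        db.execute(
            "DELETE FROM refresh_locks WHERE connection_id = ? AND owner = ?",
            (connection_id, owner),
        )
```

If a replica crashes after it sent the refresh token, its lease expires, but the stored hold still stops the next holder from sending that token again.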

Call the refresh function for each customer more often than every 10 minutes, so that at least one call falls in the last 10 minutes before the access token expires.

`refresh_connection()` (typescript, go, java, php: `refreshConnection()`; csharp: `Connections.RefreshConnection()`) fails with `RefreshOnHoldError` (csharp, java, php: `RefreshOnHoldException`) when a refresh token must not be sent again. It also fails on every later call for that customer. The stored record keeps `on_hold` (typescript, java, php: `onHold`; csharp, go: `OnHold`) and `hold_reason` (typescript, java, php: `holdReason`; csharp, go: `HoldReason`), so that you can tell later why the hold was set. When only the write failed, the error’s `new_tokens` (typescript, java, php: `newTokens`; csharp, go: `NewTokens`) holds the tokens to store.

The following setup defines the shared names. You write `load_tokens()` (typescript, go, java, php: `loadTokens()`; csharp: `LoadTokens()`) and `save_tokens()` (typescript, go, java, php: `saveTokens()`; csharp: `SaveTokens()`) for your own secret store.

<CodeGroup exclude="shell:cURL, shell:CLI">
  <CodeGroupItem language="cURL">
    This setup goes with the refresh function that follows, which needs more logic than a single shell command. Write both in your application’s language.
  </CodeGroupItem>

  <CodeGroupItem language="CLI">
    This setup goes with the refresh function that follows, which needs more logic than a single shell command. Write both in your application’s language.
  </CodeGroupItem>

  ```python Python
  import os
  import threading
  import time
  from collections import defaultdict
  from dataclasses import dataclass, field, replace
  from pathlib import Path

  import httpx2  # comes with the Anthropic SDK

  TOKEN_URL = "https://auth.claude.com/v1/oauth/token"
  CLIENT_ID = "clid_01ABcDeFgHiJkLmNoPqRsTuV"
  JWT_BEARER = "urn:ietf:params:oauth:client-assertion-type:jwt-bearer"
  REFRESH_MARGIN_SECONDS = 600
  REQUEST_TIMEOUT = httpx2.Timeout(10, connect=2)
  SECOND_REQUEST_DEADLINE_SECONDS = 4  # keep this under the 10-second read timeout


  @dataclass
  class ConnectionTokens:
      refresh_token: str = field(repr=False)
      access_token: str = field(repr=False)
      expires_at: int  # Unix seconds
      refresh_expires_at: int  # Unix seconds
      on_hold: bool = False  # True: the refresh token might have been used
      hold_reason: str | None = None  # "lost" or "invalid_grant"


  class RefreshOnHoldError(Exception):
      """The refresh token must not be sent again. Don't catch this to try again.

      If new_tokens is set, only the write failed: store those tokens.
      """

      new_tokens: ConnectionTokens | None = None


  def client_assertion() -> str:
      """Reads the JWT that authenticates your app to auth.claude.com."""
      return Path(os.environ["CLIENT_ASSERTION_FILE"]).read_text().strip()


  def load_tokens(connection_id: str) -> ConnectionTokens:
      """Reads the connection's newest tokens from your secret store."""
      raise NotImplementedError("Read the tokens from your secret store.")


  def save_tokens(connection_id: str, tokens: ConnectionTokens) -> None:
      """Writes the connection's newest tokens to your secret store."""
      raise NotImplementedError("Write the tokens to your secret store.")
  ```

  ```typescript TypeScript
  import { readFile } from "node:fs/promises";
  import type { IncomingHttpHeaders } from "node:http";
  import { request } from "node:https";

  const TOKEN_URL = "https://auth.claude.com/v1/oauth/token";
  const CLIENT_ID = "clid_01ABcDeFgHiJkLmNoPqRsTuV";
  const JWT_BEARER = "urn:ietf:params:oauth:client-assertion-type:jwt-bearer";
  const REFRESH_MARGIN_SECONDS = 600;
  const SECOND_REQUEST_DEADLINE_MS = 4_000; // keep this under the 10-second timeout

  interface ConnectionTokens {
    refreshToken: string;
    accessToken: string;
    expiresAt: number; // Unix seconds
    refreshExpiresAt: number; // Unix seconds
    onHold?: boolean; // true: the refresh token might have been used
    holdReason?: "lost" | "invalid_grant";
  }

  /** The refresh token must not be sent again. Don't catch this to try again. */
  class RefreshOnHoldError extends Error {
    override name = "RefreshOnHoldError";
    readonly #newTokens?: ConnectionTokens; // private, so that printing the error doesn't show them

    constructor(message: string, newTokens?: ConnectionTokens) {
      super(message);
      this.#newTokens = newTokens;
    }

    /** If set, only the write failed: store these tokens. */
    get newTokens() {
      return this.#newTokens;
    }
  }

  /** Reads the JWT that authenticates your app to auth.claude.com. */
  async function clientAssertion(): Promise<string> {
    return (await readFile(process.env.CLIENT_ASSERTION_FILE!, "utf8")).trim();
  }

  /** Reads the connection's newest tokens from your secret store. */
  async function loadTokens(connectionId: string): Promise<ConnectionTokens> {
    throw new Error("Read the tokens from your secret store.");
  }

  /** Writes the connection's newest tokens to your secret store. */
  async function saveTokens(connectionId: string, tokens: ConnectionTokens): Promise<void> {
    throw new Error("Write the tokens to your secret store.");
  }
  ```

  ```csharp C#
  using System.Collections.Concurrent;
  using System.Diagnostics;
  using System.Text;
  using System.Text.Json;

  record ConnectionTokens(
      string RefreshToken,
      string AccessToken,
      long ExpiresAt, // Unix seconds
      long RefreshExpiresAt, // Unix seconds
      bool OnHold = false, // true: the refresh token might have been used
      string? HoldReason = null // "lost" or "invalid_grant"
  )
  {
      // Keeps the tokens out of logs.
      public override string ToString() =>
          $"ConnectionTokens {{ ExpiresAt = {ExpiresAt}, OnHold = {OnHold}, HoldReason = {HoldReason} }}";
  }

  /// <summary>The refresh token must not be sent again. Don't catch this to try again.</summary>
  class RefreshOnHoldException(string message) : Exception(message)
  {
      /// <summary>If set, only the write failed: store these tokens.</summary>
      public ConnectionTokens? NewTokens { get; init; }
  }

  static partial class Connections
  {
      const string TokenUrl = "https://auth.claude.com/v1/oauth/token";
      const string ClientId = "clid_01ABcDeFgHiJkLmNoPqRsTuV";
      const string JwtBearer = "urn:ietf:params:oauth:client-assertion-type:jwt-bearer";
      const int RefreshMarginSeconds = 600;
      static readonly TimeSpan SecondRequestDeadline = TimeSpan.FromSeconds(4); // keep this under the 10-second timeout

      /// <summary>Reads the JWT that authenticates your app to auth.claude.com.</summary>
      static string ClientAssertion() =>
          File.ReadAllText(Environment.GetEnvironmentVariable("CLIENT_ASSERTION_FILE")!).Trim();

      /// <summary>Reads the connection's newest tokens from your secret store.</summary>
      static Task<ConnectionTokens> LoadTokens(string connectionId) =>
          throw new NotImplementedException("Read the tokens from your secret store.");

      /// <summary>Writes the connection's newest tokens to your secret store.</summary>
      static Task SaveTokens(string connectionId, ConnectionTokens tokens) =>
          throw new NotImplementedException("Write the tokens to your secret store.");
  }
  ```

  ```go Go
  import (
  	"bytes"
  	"encoding/json"
  	"errors"
  	"fmt"
  	"io"
  	"net"
  	"net/http"
  	"net/http/httptrace"
  	"os"
  	"strings"
  	"sync"
  	"time"
  )

  const (
  	tokenURL              = "https://auth.claude.com/v1/oauth/token"
  	clientID              = "clid_01ABcDeFgHiJkLmNoPqRsTuV"
  	jwtBearer             = "urn:ietf:params:oauth:client-assertion-type:jwt-bearer"
  	refreshMargin         = 10 * time.Minute
  	secondRequestDeadline = 4 * time.Second // keep this under the 10-second timeout
  )

  var httpClient = &http.Client{
  	Timeout: 10 * time.Second,
  	Transport: &http.Transport{
  		Proxy:               http.ProxyFromEnvironment,
  		DialContext:         (&net.Dialer{Timeout: 2 * time.Second}).DialContext,
  		TLSHandshakeTimeout: 2 * time.Second,
  	},
  	CheckRedirect: func(*http.Request, []*http.Request) error { return http.ErrUseLastResponse },
  }

  type ConnectionTokens struct {
  	RefreshToken     string
  	AccessToken      string
  	ExpiresAt        int64  // Unix seconds
  	RefreshExpiresAt int64  // Unix seconds
  	OnHold           bool   // true: the refresh token might have been used
  	HoldReason       string // "lost" or "invalid_grant"
  }

  // String keeps the tokens out of logs.
  func (t ConnectionTokens) String() string {
  	return fmt.Sprintf("ConnectionTokens{ExpiresAt: %d, OnHold: %t, HoldReason: %q}", t.ExpiresAt, t.OnHold, t.HoldReason)
  }

  // RefreshOnHoldError means the refresh token must not be sent again. Don't try again.
  type RefreshOnHoldError struct {
  	Message   string
  	NewTokens *ConnectionTokens // if set, only the write failed: store these tokens
  }

  func (e *RefreshOnHoldError) Error() string { return e.Message }

  // clientAssertion reads the JWT that authenticates your app to auth.claude.com.
  func clientAssertion() (string, error) {
  	jwt, err := os.ReadFile(os.Getenv("CLIENT_ASSERTION_FILE"))
  	return strings.TrimSpace(string(jwt)), err
  }

  // loadTokens reads the connection's newest tokens from your secret store.
  func loadTokens(connectionID string) (ConnectionTokens, error) {
  	return ConnectionTokens{}, errors.New("read the tokens from your secret store")
  }

  // saveTokens writes the connection's newest tokens to your secret store.
  func saveTokens(connectionID string, tokens ConnectionTokens) error {
  	return errors.New("write the tokens to your secret store")
  }
  ```

  ```java Java
  import module java.base;
  import module java.net.http;
  import com.fasterxml.jackson.databind.JsonNode;
  import com.fasterxml.jackson.databind.ObjectMapper; // Jackson comes with the Anthropic SDK

  static final URI TOKEN_URL = URI.create("https://auth.claude.com/v1/oauth/token");
  static final String CLIENT_ID = "clid_01ABcDeFgHiJkLmNoPqRsTuV";
  static final String JWT_BEARER = "urn:ietf:params:oauth:client-assertion-type:jwt-bearer";
  static final long REFRESH_MARGIN_SECONDS = 600;
  static final Duration SECOND_REQUEST_DEADLINE = Duration.ofSeconds(4); // keep this under the 10-second read timeout

  record ConnectionTokens(
      String refreshToken,
      String accessToken,
      long expiresAt, // Unix seconds
      long refreshExpiresAt, // Unix seconds
      boolean onHold, // true: the refresh token might have been used
      String holdReason // "lost" or "invalid_grant"
  ) {
      @Override // keeps the tokens out of logs
      public String toString() {
          return "ConnectionTokens[expiresAt=" + expiresAt + ", onHold=" + onHold + ", holdReason=" + holdReason + "]";
      }

      ConnectionTokens withHold(String reason) {
          return new ConnectionTokens(refreshToken, accessToken, expiresAt, refreshExpiresAt, true, reason);
      }
  }

  record AccessToken(String value, long expiresAt /* Unix seconds */) {
      @Override // keeps the token out of logs
      public String toString() {
          return "AccessToken[expiresAt=" + expiresAt + "]";
      }
  }

  /** The refresh token must not be sent again. Don't catch this to try again. */
  static class RefreshOnHoldException extends RuntimeException {
      /** If set, only the write failed: store these tokens. */
      ConnectionTokens newTokens;

      RefreshOnHoldException(String message) {
          super(message);
      }
  }

  /** Reads the JWT that authenticates your app to auth.claude.com. */
  String clientAssertion() throws IOException {
      return Files.readString(Path.of(System.getenv("CLIENT_ASSERTION_FILE"))).strip();
  }

  /** Reads the connection's newest tokens from your secret store. */
  ConnectionTokens loadTokens(String connectionId) throws IOException {
      throw new UnsupportedOperationException("Read the tokens from your secret store.");
  }

  /** Writes the connection's newest tokens to your secret store. */
  void saveTokens(String connectionId, ConnectionTokens tokens) throws IOException {
      throw new UnsupportedOperationException("Write the tokens to your secret store.");
  }
  ```

  ```php PHP
  const TOKEN_URL = 'https://auth.claude.com/v1/oauth/token';
  const CLIENT_ID = 'clid_01ABcDeFgHiJkLmNoPqRsTuV';
  const JWT_BEARER = 'urn:ietf:params:oauth:client-assertion-type:jwt-bearer';
  const REFRESH_MARGIN_SECONDS = 600;
  const SECOND_REQUEST_DEADLINE_SECONDS = 4; // keep this under the 10-second timeout

  final class ConnectionTokens
  {
      public function __construct(
          public readonly string $refreshToken,
          public readonly string $accessToken,
          public readonly int $expiresAt, // Unix seconds
          public readonly int $refreshExpiresAt, // Unix seconds
          public readonly bool $onHold = false, // true: the refresh token might have been used
          public readonly ?string $holdReason = null, // 'lost' or 'invalid_grant'
      ) {}

      /** Keeps the tokens out of var_dump and print_r. */
      public function __debugInfo(): array
      {
          return ['expiresAt' => $this->expiresAt, 'onHold' => $this->onHold, 'holdReason' => $this->holdReason];
      }

      public function withHold(string $reason): self
      {
          return new self(
              refreshToken: $this->refreshToken,
              accessToken: $this->accessToken,
              expiresAt: $this->expiresAt,
              refreshExpiresAt: $this->refreshExpiresAt,
              onHold: true,
              holdReason: $reason,
          );
      }
  }

  /** The refresh token must not be sent again. Don't catch this to try again. */
  final class RefreshOnHoldException extends \RuntimeException
  {
      /** If set, only the write failed: store these tokens. */
      public ?ConnectionTokens $newTokens = null;
  }

  /** Reads the JWT that authenticates your app to auth.claude.com. */
  function clientAssertion(): string
  {
      $jwt = file_get_contents((string) getenv('CLIENT_ASSERTION_FILE'))
          ?: throw new \RuntimeException('Cannot read the client assertion file');
      return trim($jwt);
  }

  /** Reads the connection's newest tokens from your secret store. */
  function loadTokens(string $connectionId): ConnectionTokens
  {
      throw new \LogicException('Read the tokens from your secret store.');
  }

  /** Writes the connection's newest tokens to your secret store. */
  function saveTokens(string $connectionId, ConnectionTokens $tokens): void
  {
      throw new \LogicException('Write the tokens to your secret store.');
  }
  ```

  ```ruby Ruby
  require "json"
  require "net/http"

  TOKEN_URL = URI("https://auth.claude.com/v1/oauth/token")
  CLIENT_ID = "clid_01ABcDeFgHiJkLmNoPqRsTuV"
  JWT_BEARER = "urn:ietf:params:oauth:client-assertion-type:jwt-bearer"
  REFRESH_MARGIN_SECONDS = 600
  SECOND_REQUEST_DEADLINE_SECONDS = 4 # keep this under the 10-second read timeout

  ConnectionTokens = Data.define(
    :refresh_token,
    :access_token,
    :expires_at, # Unix seconds
    :refresh_expires_at, # Unix seconds
    :on_hold, # true: the refresh token might have been used
    :hold_reason # "lost" or "invalid_grant"
  ) do
    def initialize(on_hold: false, hold_reason: nil, **) = super

    # Keeps the tokens out of logs.
    def inspect = "#<data ConnectionTokens expires_at=#{expires_at} on_hold=#{on_hold} hold_reason=#{hold_reason.inspect}>"
    alias_method :to_s, :inspect
  end

  # The refresh token must not be sent again. Don't rescue this to try again.
  # If new_tokens is set, only the write failed: store those tokens.
  class RefreshOnHoldError < StandardError
    attr_accessor :new_tokens
  end

  # Reads the JWT that authenticates your app to auth.claude.com.
  def client_assertion = File.read(ENV.fetch("CLIENT_ASSERTION_FILE")).strip

  # Reads the connection's newest tokens from your secret store.
  def load_tokens(connection_id)
    raise NotImplementedError, "Read the tokens from your secret store."
  end

  # Writes the connection's newest tokens to your secret store.
  def save_tokens(connection_id, tokens)
    raise NotImplementedError, "Write the tokens to your secret store."
  end
  ```

  ```rust Rust
  // cargo add reqwest --features json
  // cargo add tokio --features full
  // cargo add anyhow serde_json thiserror
  use std::{
      collections::HashMap,
      env, fmt,
      sync::{Arc, LazyLock},
      time::{Duration, Instant, UNIX_EPOCH},
  };

  use anyhow::{Result, bail, ensure};
  use reqwest::{StatusCode, redirect, retry};
  use serde_json::{Value, json};
  use tokio::{fs, sync::Mutex, time::sleep};

  const TOKEN_URL: &str = "https://auth.claude.com/v1/oauth/token";
  const CLIENT_ID: &str = "clid_01ABcDeFgHiJkLmNoPqRsTuV";
  const JWT_BEARER: &str = "urn:ietf:params:oauth:client-assertion-type:jwt-bearer";
  const REFRESH_MARGIN_SECONDS: u64 = 600;
  const CONNECT_TIMEOUT: Duration = Duration::from_secs(2);
  const REQUEST_TIMEOUT: Duration = Duration::from_secs(10);
  // Keep this under the 10-second request timeout.
  const SECOND_REQUEST_DEADLINE: Duration = Duration::from_secs(4);

  #[derive(Clone, Copy, Debug)]
  enum HoldReason {
      Lost,
      InvalidGrant,
  }

  #[derive(Clone)]
  struct ConnectionTokens {
      refresh_token: String,
      access_token: String,
      expires_at: u64,         // Unix seconds
      refresh_expires_at: u64, // Unix seconds
      on_hold: bool,           // true: the refresh token might have been used
      hold_reason: Option<HoldReason>,
  }

  // Keeps the tokens out of logs.
  impl fmt::Debug for ConnectionTokens {
      fn fmt(&self, formatter: &mut fmt::Formatter<'_>) -> fmt::Result {
          formatter.write_str("ConnectionTokens { .. }")
      }
  }

  /// The refresh token must not be sent again. Don't handle this by trying again.
  ///
  /// If `new_tokens` is set, only the write failed: store those tokens.
  #[derive(Debug, thiserror::Error)]
  #[error(
      "Connection {connection_id} is on hold. {reason} Don't send its refresh token again: that \
       can end the customer's link. See \"If a refresh fails\" in the Linked billing docs."
  )]
  struct RefreshOnHoldError {
      connection_id: String,
      reason: String,
      new_tokens: Option<ConnectionTokens>,
  }

  /// Reads the JWT that authenticates your app to auth.claude.com.
  async fn client_assertion() -> Result<String> {
      let assertion = fs::read_to_string(env::var("CLIENT_ASSERTION_FILE")?).await?;
      Ok(assertion.trim().to_owned())
  }

  /// Reads the connection's newest tokens from your secret store.
  async fn load_tokens(connection_id: &str) -> Result<ConnectionTokens> {
      unimplemented!("Read the tokens from your secret store.")
  }

  /// Writes the connection's newest tokens to your secret store.
  async fn save_tokens(connection_id: &str, tokens: &ConnectionTokens) -> Result<()> {
      unimplemented!("Write the tokens to your secret store.")
  }
  ```
</CodeGroup>

The following refresh function uses that setup:

<CodeGroup exclude="shell:cURL, shell:CLI">
  <CodeGroupItem language="cURL">
    This refresh needs more logic than a single shell command. Write it in your application’s language.
  </CodeGroupItem>

  <CodeGroupItem language="CLI">
    This refresh needs more logic than a single shell command. Write it in your application’s language.
  </CodeGroupItem>

  ```python Python
  connection_locks: defaultdict[str, threading.Lock] = defaultdict(threading.Lock)


  def error_body(response: httpx2.Response) -> dict:
      try:
          body = response.json()
      except ValueError:
          return {}
      return body if isinstance(body, dict) else {}


  def is_lost(response: httpx2.Response) -> bool:
      """True for a 5xx response that can follow a refresh that took effect."""
      if response.status_code < 500:
          return False
      refused = (
          response.status_code == 503
          and error_body(response).get("type") == "error"
          and "retry-after" in response.headers
      )
      return not refused


  def hold_error(connection_id: str, reason: str) -> RefreshOnHoldError:
      return RefreshOnHoldError(
          f"Connection {connection_id} is on hold. {reason} Don't send its refresh token"
          " again: that can end the customer's link. See"
          ' "If a refresh fails" in the Linked billing docs.'
      )


  def refresh_connection(connection_id: str, *, force: bool = False) -> tuple[str, int]:
      """Returns a current access token and its expiry time in Unix seconds.

      Call this from your schedule. Pass force=True to refresh a token that isn't
      close to its expiry. Raises RefreshOnHoldError when the refresh token must not be
      sent again, and httpx2.HTTPStatusError for a refusal that keeps it.
      """
      # This lock works inside one process only.
      with connection_locks[connection_id]:
          tokens = load_tokens(connection_id)
          if tokens.on_hold:
              raise hold_error(connection_id, f"Reason: {tokens.hold_reason}.")
          if not force and tokens.expires_at - time.time() > REFRESH_MARGIN_SECONDS:
              return tokens.access_token, tokens.expires_at
          request = {
              "grant_type": "refresh_token",
              "refresh_token": tokens.refresh_token,
              "client_id": CLIENT_ID,
              "client_assertion_type": JWT_BEARER,
              "client_assertion": client_assertion(),
          }
          # Hold first, so that the hold stays if the process stops mid-refresh.
          held = replace(tokens, on_hold=True, hold_reason="lost")
          save_tokens(connection_id, held)
          issued_at = int(time.time())
          started = time.monotonic()
          # Don't add retries: a late retry ends the customer's link.
          try:
              response = httpx2.post(TOKEN_URL, json=request, timeout=REQUEST_TIMEOUT)
              lost = is_lost(response)
          except (httpx2.ConnectError, httpx2.ConnectTimeout):
              # The refresh token never left this process, so take the hold off.
              save_tokens(connection_id, tokens)
              raise
          except httpx2.TransportError:
              lost = True
          if lost:
              if time.monotonic() - started > SECOND_REQUEST_DEADLINE_SECONDS:
                  raise hold_error(connection_id, "A refresh got no usable answer.")
              try:
                  response = httpx2.post(TOKEN_URL, json=request, timeout=REQUEST_TIMEOUT)
              except httpx2.TransportError:
                  raise hold_error(
                      connection_id, "Two refreshes got no answer."
                  ) from None
              if response.status_code != 200:
                  raise hold_error(connection_id, "The second refresh failed.")
          if error_body(response).get("error") == "invalid_grant":
              save_tokens(connection_id, replace(held, hold_reason="invalid_grant"))
              raise hold_error(connection_id, "The refresh returned invalid_grant.")
          if response.status_code != 200:
              # A refusal that keeps the refresh token, so take the hold off.
              save_tokens(connection_id, tokens)
              response.raise_for_status()
          body = response.json()
          tokens = ConnectionTokens(
              refresh_token=body["refresh_token"],
              access_token=body["access_token"],
              expires_at=issued_at + body["expires_in"],
              refresh_expires_at=issued_at + body["refresh_token_expires_in"],
          )
          # Retry only the write. Don't refresh again.
          for attempt in range(5):
              try:
                  save_tokens(connection_id, tokens)
                  return tokens.access_token, tokens.expires_at
              except OSError:  # your secret store's error type
                  if attempt < 4:
                      time.sleep(2**attempt)
          error = hold_error(
              connection_id,
              "The refresh succeeded, but the new tokens could not be saved.",
          )
          error.new_tokens = tokens
          raise error
  ```

  ```typescript TypeScript
  const connectionLocks = new Map<string, Promise<unknown>>();

  function withConnectionLock<T>(connectionId: string, work: () => Promise<T>): Promise<T> {
    const result = (connectionLocks.get(connectionId) ?? Promise.resolve()).then(work, work);
    connectionLocks.set(
      connectionId,
      result.catch(() => {})
    );
    return result;
  }

  class NotSent extends Error {}

  interface TokenResponse {
    status: number;
    headers: IncomingHttpHeaders;
    text: string;
  }

  function post(body: string): Promise<TokenResponse> {
    return new Promise((resolve, reject) => {
      let connected = false;
      const req = request(
        TOKEN_URL,
        {
          method: "POST",
          agent: false, // a new connection for each request
          headers: { "content-type": "application/json" },
          signal: AbortSignal.timeout(10_000)
        },
        (response) => {
          let text = "";
          response.setEncoding("utf8");
          response.on("data", (chunk: string) => (text += chunk));
          response.on("end", () =>
            resolve({ status: response.statusCode!, headers: response.headers, text })
          );
          response.on("error", reject);
        }
      );
      const connectTimer = setTimeout(
        () => req.destroy(new Error("No connection in 2 seconds")),
        2_000
      );
      req.on("socket", (socket) =>
        socket.once("secureConnect", () => {
          connected = true;
          clearTimeout(connectTimer);
        })
      );
      req.on("error", (error) => {
        clearTimeout(connectTimer);
        reject(connected ? error : new NotSent(error.message, { cause: error }));
      });
      req.end(body);
    });
  }

  function errorBody(response: TokenResponse): Record<string, unknown> {
    try {
      const body: unknown = JSON.parse(response.text);
      return typeof body === "object" && body !== null ? (body as Record<string, unknown>) : {};
    } catch {
      return {};
    }
  }

  /** True for a 5xx response that can follow a refresh that took effect. */
  function isLost(response: TokenResponse): boolean {
    if (response.status < 500) {
      return false;
    }
    const refused =
      response.status === 503 &&
      errorBody(response).type === "error" &&
      "retry-after" in response.headers;
    return !refused;
  }

  function holdError(
    connectionId: string,
    reason: string,
    newTokens?: ConnectionTokens
  ): RefreshOnHoldError {
    return new RefreshOnHoldError(
      `Connection ${connectionId} is on hold. ${reason} Don't send its refresh token again: ` +
        'that can end the customer\'s link. See "If a refresh fails" in the Linked billing docs.',
      newTokens
    );
  }

  /**
   * Returns a current access token and its expiry time in Unix seconds.
   *
   * Call this from your schedule. Pass force: true to refresh a token that isn't
   * close to its expiry. Throws RefreshOnHoldError when the refresh token must not be
   * sent again, and an Error for a refusal that keeps it.
   */
  function refreshConnection(connectionId: string, { force = false } = {}) {
    // This lock works inside one process only.
    return withConnectionLock(connectionId, async () => {
      const tokens = await loadTokens(connectionId);
      if (tokens.onHold) {
        throw holdError(connectionId, `Reason: ${tokens.holdReason}.`);
      }
      if (!force && tokens.expiresAt - Date.now() / 1000 > REFRESH_MARGIN_SECONDS) {
        return { accessToken: tokens.accessToken, expiresAt: tokens.expiresAt };
      }
      const body = JSON.stringify({
        grant_type: "refresh_token",
        refresh_token: tokens.refreshToken,
        client_id: CLIENT_ID,
        client_assertion_type: JWT_BEARER,
        client_assertion: await clientAssertion()
      });
      // Hold first, so that the hold stays if the process stops mid-refresh.
      const held: ConnectionTokens = { ...tokens, onHold: true, holdReason: "lost" };
      await saveTokens(connectionId, held);
      const issuedAt = Math.floor(Date.now() / 1000);
      const started = performance.now();
      // Don't add retries: a late retry ends the customer's link.
      let response: TokenResponse | undefined;
      try {
        response = await post(body);
      } catch (error) {
        if (error instanceof NotSent) {
          // The refresh token never left this process, so take the hold off.
          await saveTokens(connectionId, tokens);
          throw error;
        }
      }
      if (!response || isLost(response)) {
        if (performance.now() - started > SECOND_REQUEST_DEADLINE_MS) {
          throw holdError(connectionId, "A refresh got no usable answer.");
        }
        try {
          response = await post(body);
        } catch {
          throw holdError(connectionId, "Two refreshes got no answer.");
        }
        if (response.status !== 200) {
          throw holdError(connectionId, "The second refresh failed.");
        }
      }
      if (errorBody(response).error === "invalid_grant") {
        await saveTokens(connectionId, { ...held, holdReason: "invalid_grant" });
        throw holdError(connectionId, "The refresh returned invalid_grant.");
      }
      if (response.status !== 200) {
        // A refusal that keeps the refresh token, so take the hold off.
        await saveTokens(connectionId, tokens);
        throw new Error(`Refresh failed: ${response.status} ${response.text}`);
      }
      const answer = JSON.parse(response.text);
      const newTokens: ConnectionTokens = {
        refreshToken: answer.refresh_token,
        accessToken: answer.access_token,
        expiresAt: issuedAt + answer.expires_in,
        refreshExpiresAt: issuedAt + answer.refresh_token_expires_in
      };
      // Retry only the write. Don't refresh again.
      for (let attempt = 0; attempt < 5; attempt++) {
        try {
          await saveTokens(connectionId, newTokens);
          return { accessToken: newTokens.accessToken, expiresAt: newTokens.expiresAt };
        } catch {
          // The write failed. Wait 1, 2, 4, then 8 seconds between attempts.
          if (attempt < 4) {
            await new Promise((wake) => setTimeout(wake, 2 ** attempt * 1000));
          }
        }
      }
      throw holdError(
        connectionId,
        "The refresh succeeded, but the new tokens could not be saved.",
        newTokens
      );
    });
  }
  ```

  ```csharp C#
  static partial class Connections
  {
      static readonly ConcurrentDictionary<string, SemaphoreSlim> ConnectionLocks = new();

      static readonly HttpClient Http = new(new SocketsHttpHandler
      {
          ConnectTimeout = TimeSpan.FromSeconds(2),
          AllowAutoRedirect = false,
          PooledConnectionLifetime = TimeSpan.Zero, // a new connection for each request
      })
      { Timeout = Timeout.InfiniteTimeSpan }; // Post sets the 10-second timeout

      static async Task<(HttpResponseMessage? Response, string Body, Exception? Error, bool Connected)> Post(
          string body)
      {
          using var request = new HttpRequestMessage(HttpMethod.Post, TokenUrl)
          {
              Content = new StringContent(body, Encoding.UTF8, "application/json"),
          };
          using var timeout = new CancellationTokenSource(TimeSpan.FromSeconds(10));
          try
          {
              var response = await Http.SendAsync(request, timeout.Token);
              return (response, await response.Content.ReadAsStringAsync(timeout.Token), null, true);
          }
          catch (HttpRequestException e) when (e.HttpRequestError is HttpRequestError.ConnectionError
              or HttpRequestError.NameResolutionError or HttpRequestError.SecureConnectionError)
          {
              return (null, "", e, false);
          }
          catch (TaskCanceledException e) when (!timeout.IsCancellationRequested)
          {
              return (null, "", e, false); // the 2-second connect timeout
          }
          catch (Exception e) when (e is HttpRequestException or TaskCanceledException)
          {
              return (null, "", e, true); // a dropped connection or a timeout
          }
      }

      static JsonElement ErrorBody(string body)
      {
          try
          {
              using var document = JsonDocument.Parse(body);
              var parsed = document.RootElement;
              return parsed.ValueKind == JsonValueKind.Object ? parsed.Clone() : default;
          }
          catch (JsonException)
          {
              return default;
          }
      }

      static string? ErrorField(string body, string name) =>
          ErrorBody(body) is { ValueKind: JsonValueKind.Object } error && error.TryGetProperty(name, out var value)
              ? value.ToString()
              : null;

      /// <summary>True for a 5xx response that can follow a refresh that took effect.</summary>
      static bool IsLost(HttpResponseMessage response, string body)
      {
          if ((int)response.StatusCode < 500) return false;
          var refused = (int)response.StatusCode == 503
              && ErrorField(body, "type") == "error"
              && response.Headers.Contains("retry-after");
          return !refused;
      }

      static RefreshOnHoldException HoldError(string connectionId, string reason) => new(
          $"Connection {connectionId} is on hold. {reason} Don't send its refresh token again: " +
          "that can end the customer's link. See \"If a refresh fails\" in the Linked billing docs.");

      /// <summary>
      /// Returns a current access token and its expiry time in Unix seconds.
      /// Call this from your schedule. Pass force: true to refresh a token that isn't
      /// close to its expiry. Throws RefreshOnHoldException when the refresh token must not be
      /// sent again, and HttpRequestException for a refusal that keeps it.
      /// </summary>
      public static async Task<(string AccessToken, long ExpiresAt)> RefreshConnection(
          string connectionId, bool force = false)
      {
          // This lock works inside one process only.
          var connectionLock = ConnectionLocks.GetOrAdd(connectionId, _ => new SemaphoreSlim(1, 1));
          await connectionLock.WaitAsync();
          try
          {
              var tokens = await LoadTokens(connectionId);
              if (tokens.OnHold) throw HoldError(connectionId, $"Reason: {tokens.HoldReason}.");
              if (!force && tokens.ExpiresAt - DateTimeOffset.UtcNow.ToUnixTimeSeconds() > RefreshMarginSeconds)
              {
                  return (tokens.AccessToken, tokens.ExpiresAt);
              }
              var request = JsonSerializer.Serialize(new Dictionary<string, string>
              {
                  ["grant_type"] = "refresh_token",
                  ["refresh_token"] = tokens.RefreshToken,
                  ["client_id"] = ClientId,
                  ["client_assertion_type"] = JwtBearer,
                  ["client_assertion"] = ClientAssertion(),
              });
              // Hold first, so that the hold stays if the process stops mid-refresh.
              var held = tokens with { OnHold = true, HoldReason = "lost" };
              await SaveTokens(connectionId, held);
              var issuedAt = DateTimeOffset.UtcNow.ToUnixTimeSeconds();
              var started = Stopwatch.StartNew();
              // Send at most the one extra request below: a late retry ends the customer's link.
              var (response, body, error, connected) = await Post(request);
              if (!connected)
              {
                  // The refresh token never left this process, so take the hold off.
                  await SaveTokens(connectionId, tokens);
                  throw new HttpRequestException("Couldn't connect to auth.claude.com.", error);
              }
              if (response is null || IsLost(response, body))
              {
                  if (started.Elapsed > SecondRequestDeadline)
                      throw HoldError(connectionId, "A refresh got no usable answer.");
                  (response, body, _, _) = await Post(request);
                  if (response is null) throw HoldError(connectionId, "Two refreshes got no answer.");
                  if ((int)response.StatusCode != 200) throw HoldError(connectionId, "The second refresh failed.");
              }
              if (ErrorField(body, "error") == "invalid_grant")
              {
                  await SaveTokens(connectionId, held with { HoldReason = "invalid_grant" });
                  throw HoldError(connectionId, "The refresh returned invalid_grant.");
              }
              if ((int)response.StatusCode != 200)
              {
                  // A refusal that keeps the refresh token, so take the hold off.
                  await SaveTokens(connectionId, tokens);
                  throw new HttpRequestException($"Refresh failed: {(int)response.StatusCode} {body}",
                      null, response.StatusCode);
              }
              using var document = JsonDocument.Parse(body);
              var answer = document.RootElement;
              var newTokens = new ConnectionTokens(
                  RefreshToken: answer.GetProperty("refresh_token").GetString()!,
                  AccessToken: answer.GetProperty("access_token").GetString()!,
                  ExpiresAt: issuedAt + answer.GetProperty("expires_in").GetInt64(),
                  RefreshExpiresAt: issuedAt + answer.GetProperty("refresh_token_expires_in").GetInt64());
              // Retry only the write. Don't refresh again.
              for (var attempt = 0; attempt < 5; attempt++)
              {
                  try
                  {
                      await SaveTokens(connectionId, newTokens);
                      return (newTokens.AccessToken, newTokens.ExpiresAt);
                  }
                  catch (IOException) // your secret store's error type
                  {
                      if (attempt < 4) await Task.Delay(TimeSpan.FromSeconds(1 << attempt));
                  }
              }
              throw new RefreshOnHoldException(HoldError(connectionId,
                  "The refresh succeeded, but the new tokens could not be saved.").Message)
              { NewTokens = newTokens };
          }
          finally
          {
              connectionLock.Release();
          }
      }
  }
  ```

  ```go Go
  var connectionLocks sync.Map

  type tokenResponse struct {
  	status int
  	header http.Header
  	body   []byte
  }

  // post sends the refresh. connected is false if the request never left.
  func post(body []byte) (response *tokenResponse, connected bool, err error) {
  	request, err := http.NewRequest(http.MethodPost, tokenURL, bytes.NewReader(body))
  	if err != nil {
  		return nil, false, err
  	}
  	request.Header.Set("content-type", "application/json")
  	trace := &httptrace.ClientTrace{GotConn: func(httptrace.GotConnInfo) { connected = true }}
  	request = request.WithContext(httptrace.WithClientTrace(request.Context(), trace))
  	answer, err := httpClient.Do(request)
  	if err != nil {
  		return nil, connected, err
  	}
  	defer answer.Body.Close()
  	data, err := io.ReadAll(answer.Body)
  	if err != nil {
  		return nil, true, err
  	}
  	return &tokenResponse{answer.StatusCode, answer.Header, data}, true, nil
  }

  func errorBody(response *tokenResponse) map[string]any {
  	var body map[string]any
  	if json.Unmarshal(response.body, &body) != nil {
  		return map[string]any{}
  	}
  	return body
  }

  // isLost is true for a 5xx response that can follow a refresh that took effect.
  func isLost(response *tokenResponse) bool {
  	if response.status < 500 {
  		return false
  	}
  	refused := response.status == 503 &&
  		errorBody(response)["type"] == "error" &&
  		response.header.Get("retry-after") != ""
  	return !refused
  }

  func holdError(connectionID, reason string) *RefreshOnHoldError {
  	return &RefreshOnHoldError{Message: fmt.Sprintf("connection %s is on hold. %s Don't send its refresh token "+
  		"again: that can end the customer's link. See \"If a refresh fails\" in the Linked billing docs.",
  		connectionID, reason)}
  }

  // refreshConnection returns a current access token and its expiry time in Unix
  // seconds. Call it from your schedule. Pass force=true to refresh a token that
  // isn't close to its expiry. It returns a *RefreshOnHoldError when the refresh
  // token must not be sent again, and another error for a failed connection or a
  // refusal that keeps it.
  func refreshConnection(connectionID string, force bool) (string, int64, error) {
  	// This lock works inside one process only.
  	lock, _ := connectionLocks.LoadOrStore(connectionID, &sync.Mutex{})
  	lock.(*sync.Mutex).Lock()
  	defer lock.(*sync.Mutex).Unlock()

  	tokens, err := loadTokens(connectionID)
  	if err != nil {
  		return "", 0, err
  	}
  	if tokens.OnHold {
  		return "", 0, holdError(connectionID, "Reason: "+tokens.HoldReason+".")
  	}
  	if !force && time.Until(time.Unix(tokens.ExpiresAt, 0)) > refreshMargin {
  		return tokens.AccessToken, tokens.ExpiresAt, nil
  	}
  	assertion, err := clientAssertion()
  	if err != nil {
  		return "", 0, err
  	}
  	body, err := json.Marshal(map[string]string{
  		"grant_type":            "refresh_token",
  		"refresh_token":         tokens.RefreshToken,
  		"client_id":             clientID,
  		"client_assertion_type": jwtBearer,
  		"client_assertion":      assertion,
  	})
  	if err != nil {
  		return "", 0, err
  	}
  	// Hold first, so that the hold stays if the process stops mid-refresh.
  	held := tokens
  	held.OnHold, held.HoldReason = true, "lost"
  	if err := saveTokens(connectionID, held); err != nil {
  		return "", 0, err
  	}
  	issuedAt := time.Now().Unix()
  	started := time.Now()
  	// Send at most the one extra request below: a late retry ends the customer's link.
  	response, connected, err := post(body)
  	if err != nil && !connected {
  		// The refresh token never left this process, so take the hold off.
  		if saveErr := saveTokens(connectionID, tokens); saveErr != nil {
  			return "", 0, saveErr
  		}
  		return "", 0, err
  	}
  	if err != nil || isLost(response) {
  		if time.Since(started) > secondRequestDeadline {
  			return "", 0, holdError(connectionID, "A refresh got no usable answer.")
  		}
  		if response, _, err = post(body); err != nil {
  			return "", 0, holdError(connectionID, "Two refreshes got no answer.")
  		}
  		if response.status != 200 {
  			return "", 0, holdError(connectionID, "The second refresh failed.")
  		}
  	}
  	if errorBody(response)["error"] == "invalid_grant" {
  		held.HoldReason = "invalid_grant"
  		if err := saveTokens(connectionID, held); err != nil {
  			return "", 0, err
  		}
  		return "", 0, holdError(connectionID, "The refresh returned invalid_grant.")
  	}
  	if response.status != 200 {
  		// A refusal that keeps the refresh token, so take the hold off.
  		if err := saveTokens(connectionID, tokens); err != nil {
  			return "", 0, err
  		}
  		return "", 0, fmt.Errorf("refresh failed: %d %s", response.status, response.body)
  	}
  	var answer struct {
  		AccessToken           string `json:"access_token"`
  		RefreshToken          string `json:"refresh_token"`
  		ExpiresIn             int64  `json:"expires_in"`
  		RefreshTokenExpiresIn int64  `json:"refresh_token_expires_in"`
  	}
  	if err := json.Unmarshal(response.body, &answer); err != nil {
  		return "", 0, holdError(connectionID, "The refresh answer could not be read.")
  	}
  	tokens = ConnectionTokens{
  		RefreshToken:     answer.RefreshToken,
  		AccessToken:      answer.AccessToken,
  		ExpiresAt:        issuedAt + answer.ExpiresIn,
  		RefreshExpiresAt: issuedAt + answer.RefreshTokenExpiresIn,
  	}
  	// Retry only the write. Don't refresh again.
  	for attempt := range 5 {
  		if err := saveTokens(connectionID, tokens); err == nil {
  			return tokens.AccessToken, tokens.ExpiresAt, nil
  		}
  		if attempt < 4 {
  			time.Sleep(time.Second << attempt)
  		}
  	}
  	hold := holdError(connectionID, "The refresh succeeded, but the new tokens could not be saved.")
  	hold.NewTokens = &tokens
  	return "", 0, hold
  }
  ```

  ```java Java
  final Map<String, ReentrantLock> connectionLocks = new ConcurrentHashMap<>();
  final ObjectMapper mapper = new ObjectMapper();
  final HttpClient http = HttpClient.newBuilder()
      .connectTimeout(Duration.ofSeconds(2))
      .followRedirects(HttpClient.Redirect.NEVER)
      .build();

  HttpResponse<String> post(String body) throws IOException, InterruptedException {
      var request = HttpRequest.newBuilder(TOKEN_URL)
          .header("content-type", "application/json")
          .timeout(Duration.ofSeconds(10))
          .POST(HttpRequest.BodyPublishers.ofString(body))
          .build();
      return http.send(request, HttpResponse.BodyHandlers.ofString());
  }

  JsonNode errorBody(HttpResponse<String> response) {
      try {
          return mapper.readTree(response.body());
      } catch (IOException _) {
          return mapper.createObjectNode();
      }
  }

  /** True for a 5xx response that can follow a refresh that took effect. */
  boolean isLost(HttpResponse<String> response) {
      if (response.statusCode() < 500) {
          return false;
      }
      boolean refused = response.statusCode() == 503
          && errorBody(response).path("type").asText().equals("error")
          && response.headers().firstValue("retry-after").isPresent();
      return !refused;
  }

  RefreshOnHoldException holdError(String connectionId, String reason) {
      return new RefreshOnHoldException("Connection " + connectionId + " is on hold. " + reason
          + " Don't send its refresh token again: that can end the customer's link."
          + " See \"If a refresh fails\" in the Linked billing docs.");
  }

  /**
   * Returns a current access token and its expiry time in Unix seconds.
   * Call this from your schedule. Pass force = true to refresh a token that isn't
   * close to its expiry. Throws RefreshOnHoldException when the refresh token must not be
   * sent again, and IOException for a failed connection or a refusal that keeps it.
   */
  AccessToken refreshConnection(String connectionId, boolean force)
          throws IOException, InterruptedException {
      // This lock works inside one process only.
      var lock = connectionLocks.computeIfAbsent(connectionId, id -> new ReentrantLock());
      lock.lock();
      try {
          var tokens = loadTokens(connectionId);
          if (tokens.onHold()) {
              throw holdError(connectionId, "Reason: " + tokens.holdReason() + ".");
          }
          if (!force && tokens.expiresAt() - Instant.now().getEpochSecond() > REFRESH_MARGIN_SECONDS) {
              return new AccessToken(tokens.accessToken(), tokens.expiresAt());
          }
          var request = mapper.createObjectNode()
              .put("grant_type", "refresh_token")
              .put("refresh_token", tokens.refreshToken())
              .put("client_id", CLIENT_ID)
              .put("client_assertion_type", JWT_BEARER)
              .put("client_assertion", clientAssertion())
              .toString();
          // Hold first, so that the hold stays if the process stops mid-refresh.
          var held = tokens.withHold("lost");
          saveTokens(connectionId, held);
          long issuedAt = Instant.now().getEpochSecond();
          long started = System.nanoTime();
          // Send at most the one extra request below: a late retry ends the customer's link.
          HttpResponse<String> response = null;
          try {
              response = post(request);
          } catch (ConnectException | HttpConnectTimeoutException | SSLHandshakeException e) {
              // The refresh token never left this process, so take the hold off.
              saveTokens(connectionId, tokens);
              throw e;
          } catch (IOException _) {
              // The connection dropped, or no answer came in time.
          }
          if (response == null || isLost(response)) {
              if (Duration.ofNanos(System.nanoTime() - started).compareTo(SECOND_REQUEST_DEADLINE) > 0) {
                  throw holdError(connectionId, "A refresh got no usable answer.");
              }
              try {
                  response = post(request);
              } catch (IOException _) {
                  throw holdError(connectionId, "Two refreshes got no answer.");
              }
              if (response.statusCode() != 200) {
                  throw holdError(connectionId, "The second refresh failed.");
              }
          }
          if (errorBody(response).path("error").asText().equals("invalid_grant")) {
              saveTokens(connectionId, held.withHold("invalid_grant"));
              throw holdError(connectionId, "The refresh returned invalid_grant.");
          }
          if (response.statusCode() != 200) {
              // A refusal that keeps the refresh token, so take the hold off.
              saveTokens(connectionId, tokens);
              throw new IOException("Refresh failed: " + response.statusCode() + " " + response.body());
          }
          var answer = mapper.readTree(response.body());
          var newTokens = new ConnectionTokens(
              answer.get("refresh_token").asText(),
              answer.get("access_token").asText(),
              issuedAt + answer.get("expires_in").asLong(),
              issuedAt + answer.get("refresh_token_expires_in").asLong(),
              false,
              null);
          // Retry only the write. Don't refresh again.
          for (int attempt = 0; attempt < 5; attempt++) {
              try {
                  saveTokens(connectionId, newTokens);
                  return new AccessToken(newTokens.accessToken(), newTokens.expiresAt());
              } catch (IOException _) { // your secret store's error type
                  if (attempt < 4) {
                      Thread.sleep(Duration.ofSeconds(1L << attempt));
                  }
              }
          }
          var error = holdError(connectionId, "The refresh succeeded, but the new tokens could not be saved.");
          error.newTokens = newTokens;
          throw error;
      } finally {
          lock.unlock();
      }
  }
  ```

  ```php PHP
  /**
   * Sends the refresh. Returns the response, false when the request might have been sent but
   * got no answer, or curl's error message when the request never left this process.
   *
   * @return array{status: int, headers: list<string>, body: string}|false|string
   */
  function post(string $body): array|false|string
  {
      $headers = [];
      $curl = curl_init(TOKEN_URL);
      curl_setopt_array($curl, [
          CURLOPT_POST => true,
          CURLOPT_POSTFIELDS => $body,
          CURLOPT_HTTPHEADER => ['content-type: application/json'],
          CURLOPT_RETURNTRANSFER => true,
          CURLOPT_CONNECTTIMEOUT => 2,
          CURLOPT_TIMEOUT => 10,
          CURLOPT_FOLLOWLOCATION => false,
          CURLOPT_FORBID_REUSE => true, // a new connection for each request
          CURLOPT_HEADERFUNCTION => function ($curl, string $line) use (&$headers): int {
              $headers[] = strtolower(trim($line));
              return strlen($line);
          },
      ]);
      $text = curl_exec($curl);
      if (!is_string($text)) {
          // No TLS connection yet means that nothing was sent.
          return curl_getinfo($curl, CURLINFO_APPCONNECT_TIME_T) > 0 ? false : curl_error($curl);
      }
      return ['status' => curl_getinfo($curl, CURLINFO_RESPONSE_CODE), 'headers' => $headers, 'body' => $text];
  }

  /**
   * @param array{status: int, headers: list<string>, body: string} $response
   * @return array<mixed>
   */
  function errorBody(array $response): array
  {
      $body = json_decode($response['body'], associative: true);
      return is_array($body) ? $body : [];
  }

  /**
   * True for a 5xx response that can follow a refresh that took effect.
   *
   * @param array{status: int, headers: list<string>, body: string} $response
   */
  function isLost(array $response): bool
  {
      if ($response['status'] < 500) {
          return false;
      }
      $refused = $response['status'] === 503
          && (errorBody($response)['type'] ?? null) === 'error'
          && preg_grep('/^retry-after:/', $response['headers']);
      return !$refused;
  }

  function holdError(string $connectionId, string $reason): RefreshOnHoldException
  {
      return new RefreshOnHoldException(
          "Connection {$connectionId} is on hold. {$reason} Don't send its refresh token again: "
          . "that can end the customer's link. See \"If a refresh fails\" in the Linked billing docs."
      );
  }

  /**
   * Returns a current access token and its expiry time in Unix seconds.
   *
   * Call this from your schedule. Pass force: true to refresh a token that isn't
   * close to its expiry. Throws RefreshOnHoldException when the refresh token must not be
   * sent again, and \RuntimeException for a failed connection or a refusal that keeps it.
   *
   * @return array{string, int}
   */
  function refreshConnection(string $connectionId, bool $force = false): array
  {
      // This lock works on one machine only.
      $lock = fopen(sys_get_temp_dir() . '/refresh-' . hash('sha256', $connectionId) . '.lock', 'c')
          ?: throw new \RuntimeException('Cannot open the lock file');
      flock($lock, LOCK_EX);
      try {
          $tokens = loadTokens($connectionId);
          if ($tokens->onHold) {
              throw holdError($connectionId, "Reason: {$tokens->holdReason}.");
          }
          if (!$force && $tokens->expiresAt - time() > REFRESH_MARGIN_SECONDS) {
              return [$tokens->accessToken, $tokens->expiresAt];
          }
          $request = json_encode([
              'grant_type' => 'refresh_token',
              'refresh_token' => $tokens->refreshToken,
              'client_id' => CLIENT_ID,
              'client_assertion_type' => JWT_BEARER,
              'client_assertion' => clientAssertion(),
          ], JSON_THROW_ON_ERROR);
          // Hold first, so that the hold stays if the process stops mid-refresh.
          $held = $tokens->withHold('lost');
          saveTokens($connectionId, $held);
          $issuedAt = time();
          $started = hrtime(true);
          // Send at most the one extra request below: a late retry ends the customer's link.
          $response = post($request);
          if (is_string($response)) {
              // The refresh token never left this process, so take the hold off.
              saveTokens($connectionId, $tokens);
              throw new \RuntimeException("Could not connect to auth.claude.com: {$response}");
          }
          if ($response === false || isLost($response)) {
              if ((hrtime(true) - $started) / 1e9 > SECOND_REQUEST_DEADLINE_SECONDS) {
                  throw holdError($connectionId, 'A refresh got no usable answer.');
              }
              $response = post($request);
              if (!is_array($response)) {
                  throw holdError($connectionId, 'Two refreshes got no answer.');
              }
              if ($response['status'] !== 200) {
                  throw holdError($connectionId, 'The second refresh failed.');
              }
          }
          if ((errorBody($response)['error'] ?? null) === 'invalid_grant') {
              saveTokens($connectionId, $held->withHold('invalid_grant'));
              throw holdError($connectionId, 'The refresh returned invalid_grant.');
          }
          if ($response['status'] !== 200) {
              // A refusal that keeps the refresh token, so take the hold off.
              saveTokens($connectionId, $tokens);
              throw new \RuntimeException("Refresh failed: {$response['status']} {$response['body']}");
          }
          /**
           * @var array{
           *     access_token: string,
           *     refresh_token: string,
           *     expires_in: int,
           *     refresh_token_expires_in: int,
           * } $answer
           */
          $answer = json_decode($response['body'], associative: true, flags: JSON_THROW_ON_ERROR);
          $newTokens = new ConnectionTokens(
              refreshToken: $answer['refresh_token'],
              accessToken: $answer['access_token'],
              expiresAt: $issuedAt + $answer['expires_in'],
              refreshExpiresAt: $issuedAt + $answer['refresh_token_expires_in'],
          );
          // Retry only the write. Don't refresh again.
          for ($attempt = 0; $attempt < 5; $attempt++) {
              try {
                  saveTokens($connectionId, $newTokens);
                  return [$newTokens->accessToken, $newTokens->expiresAt];
              } catch (\RuntimeException) { // your secret store's error type
                  if ($attempt < 4) {
                      sleep(2 ** $attempt);
                  }
              }
          }
          $error = holdError($connectionId, 'The refresh succeeded, but the new tokens could not be saved.');
          $error->newTokens = $newTokens;
          throw $error;
      } finally {
          flock($lock, LOCK_UN);
          fclose($lock);
      }
  }
  ```

  ```ruby Ruby
  CONNECTION_LOCKS = Hash.new { |locks, connection_id| locks[connection_id] = Mutex.new }
  LOCKS_GUARD = Mutex.new

  # Raises before the request leaves if it can't connect.
  def open_connection
    Net::HTTP.start(TOKEN_URL.host, TOKEN_URL.port, use_ssl: true,
      open_timeout: 2, read_timeout: 10, write_timeout: 10, max_retries: 0)
  end

  def post(http, body)
    http.post(TOKEN_URL.path, body, "content-type" => "application/json")
  ensure
    http.finish
  end

  def error_body(response)
    body = JSON.parse(response.body.to_s)
    body.is_a?(Hash) ? body : {}
  rescue JSON::ParserError
    {}
  end

  # True for a 5xx response that can follow a refresh that took effect.
  def lost?(response)
    return false if response.code.to_i < 500

    refused = response.code == "503" &&
      error_body(response)["type"] == "error" &&
      response.key?("retry-after")
    !refused
  end

  def hold_error(connection_id, reason)
    RefreshOnHoldError.new(
      "Connection #{connection_id} is on hold. #{reason} Don't send its refresh token again: " \
      "that can end the customer's link. See \"If a refresh fails\" in the Linked billing docs."
    )
  end

  # Returns a current access token and its expiry time in Unix seconds.
  #
  # Call this from your schedule. Pass force: true to refresh a token that isn't
  # close to its expiry. Raises RefreshOnHoldError when the refresh token must not be
  # sent again, and RuntimeError for a refusal that keeps it. If the first connection
  # fails, it takes the hold off and re-raises the connection error.
  def refresh_connection(connection_id, force: false)
    # This lock works inside one process only.
    LOCKS_GUARD.synchronize { CONNECTION_LOCKS[connection_id] }.synchronize do
      tokens = load_tokens(connection_id)
      raise hold_error(connection_id, "Reason: #{tokens.hold_reason}.") if tokens.on_hold
      if !force && tokens.expires_at - Time.now.to_i > REFRESH_MARGIN_SECONDS
        return tokens.access_token, tokens.expires_at
      end

      request = {
        grant_type: "refresh_token",
        refresh_token: tokens.refresh_token,
        client_id: CLIENT_ID,
        client_assertion_type: JWT_BEARER,
        client_assertion:
      }.to_json
      # Hold first, so that the hold stays if the process stops mid-refresh.
      held = tokens.with(on_hold: true, hold_reason: "lost")
      save_tokens(connection_id, held)
      issued_at = Time.now.to_i
      started = Process.clock_gettime(Process::CLOCK_MONOTONIC)
      # Send at most the one extra request below: a late retry ends the customer's link.
      begin
        http = open_connection
      rescue
        # The refresh token never left this process, so take the hold off.
        save_tokens(connection_id, tokens)
        raise
      end
      begin
        response = post(http, request)
        lost = lost?(response)
      rescue
        lost = true
      end
      if lost
        if Process.clock_gettime(Process::CLOCK_MONOTONIC) - started > SECOND_REQUEST_DEADLINE_SECONDS
          raise hold_error(connection_id, "A refresh got no usable answer.")
        end
        begin
          response = post(open_connection, request)
        rescue
          raise hold_error(connection_id, "Two refreshes got no answer.")
        end
        raise hold_error(connection_id, "The second refresh failed.") unless response.code == "200"
      end
      if error_body(response)["error"] == "invalid_grant"
        save_tokens(connection_id, held.with(hold_reason: "invalid_grant"))
        raise hold_error(connection_id, "The refresh returned invalid_grant.")
      end
      unless response.code == "200"
        # A refusal that keeps the refresh token, so take the hold off.
        save_tokens(connection_id, tokens)
        raise "Refresh failed: #{response.code} #{response.body}"
      end
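      # The refresh took effect, so an unreadable answer must leave the hold on.
      begin
        body = JSON.parse(response.body)
        tokens = ConnectionTokens.new(
          refresh_token: body.fetch("refresh_token"),
          access_token: body.fetch("access_token"),
          expires_at: issued_at + body.fetch("expires_in"),
          refresh_expires_at: issued_at + body.fetch("refresh_token_expires_in")
        )
      rescue JSON::ParserError, KeyError, TypeError
        raise hold_error(connection_id, "The refresh answer could not be read.")
      end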
      # Retry only the write. Don't refresh again.
      5.times do |attempt|
        save_tokens(connection_id, tokens)
        return tokens.access_token, tokens.expires_at
      rescue IOError, SystemCallError # your secret store's error types
        sleep(2**attempt) if attempt < 4
      end
      error = hold_error(connection_id, "The refresh succeeded, but the new tokens could not be saved.")
      error.new_tokens = tokens
      raise error
    end
  end
  ```

  ```rust Rust
  static LOCKS: LazyLock<Mutex<HashMap<String, Arc<Mutex<()>>>>> = LazyLock::new(Mutex::default);

  async fn connection_lock(connection_id: &str) -> Arc<Mutex<()>> {
      let mut locks = LOCKS.lock().await;
      locks.entry(connection_id.to_owned()).or_default().clone()
  }

  #[derive(serde::Deserialize)]
  struct TokenResponse {
      refresh_token: String,
      access_token: String,
      expires_in: u64,
      refresh_token_expires_in: u64,
  }

  struct Reply {
      status: StatusCode,
      has_retry_after: bool,
      body: Value,
  }

  impl Reply {
      /// True for a 5xx response that can follow a refresh that took effect.
      fn is_lost(&self) -> bool {
          let refused = self.status == StatusCode::SERVICE_UNAVAILABLE
              && self.body["type"] == "error"
              && self.has_retry_after;
          self.status.is_server_error() && !refused
      }
  }

  async fn send_refresh(http: &reqwest::Client, request: &Value) -> reqwest::Result<Reply> {
      let response = http.post(TOKEN_URL).json(request).send().await?;
      Ok(Reply {
          status: response.status(),
          has_retry_after: response.headers().contains_key("retry-after"),
          body: serde_json::from_slice(&response.bytes().await?).unwrap_or_default(),
      })
  }

  /// Returns a current access token and its expiry time in Unix seconds.
  ///
  /// Call this from your schedule. Set `force` to refresh a token that isn't close to its expiry.
  /// Fails with `RefreshOnHoldError` when the refresh token must not be sent again, and with
  /// another error for a refusal that keeps it.
  async fn refresh_connection(connection_id: &str, force: bool) -> Result<(String, u64)> {
      let hold_error = |reason: &str| RefreshOnHoldError {
          connection_id: connection_id.to_owned(),
          reason: reason.to_owned(),
          new_tokens: None,
      };

      // This lock works inside one process only.
      let _guard = connection_lock(connection_id).await.lock_owned().await;
      let tokens = load_tokens(connection_id).await?;
      ensure!(
          !tokens.on_hold,
          hold_error(&format!(
              "Reason: {:?}.",
              tokens.hold_reason.unwrap_or(HoldReason::Lost)
          ))
      );
      if !force && tokens.expires_at > UNIX_EPOCH.elapsed()?.as_secs() + REFRESH_MARGIN_SECONDS {
          return Ok((tokens.access_token, tokens.expires_at));
      }

      // Don't add retries: a late retry ends the customer's link.
      let http = reqwest::Client::builder()
          .retry(retry::never())
          .redirect(redirect::Policy::none())
          .connect_timeout(CONNECT_TIMEOUT)
          .timeout(REQUEST_TIMEOUT)
          .build()?;
      let request = json!({
          "grant_type": "refresh_token",
          "refresh_token": tokens.refresh_token,
          "client_id": CLIENT_ID,
          "client_assertion_type": JWT_BEARER,
          "client_assertion": client_assertion().await?,
      });

      // Hold first, so that the hold stays if the process stops mid-refresh.
      let held = |reason| ConnectionTokens {
          on_hold: true,
          hold_reason: Some(reason),
          ..tokens.clone()
      };
      save_tokens(connection_id, &held(HoldReason::Lost)).await?;

      let issued_at = UNIX_EPOCH.elapsed()?.as_secs();
      let started = Instant::now();
      let reply = match send_refresh(&http, &request).await {
          Ok(reply) if !reply.is_lost() => reply,
          Err(error) if error.is_connect() => {
              // The refresh token never left this process, so take the hold off.
              save_tokens(connection_id, &tokens).await?;
              bail!(error);
          }
          _ if started.elapsed() > SECOND_REQUEST_DEADLINE => {
              bail!(hold_error("A refresh got no usable answer."));
          }
          _ => match send_refresh(&http, &request).await {
              Ok(reply) if reply.status == StatusCode::OK => reply,
              Ok(_) => bail!(hold_error("The second refresh failed.")),
              Err(_) => bail!(hold_error("Two refreshes got no answer.")),
          },
      };
      if reply.body["error"] == "invalid_grant" {
          save_tokens(connection_id, &held(HoldReason::InvalidGrant)).await?;
          bail!(hold_error("The refresh returned invalid_grant."));
      }
      if reply.status != StatusCode::OK {
          // A refusal that keeps the refresh token, so take the hold off.
          save_tokens(connection_id, &tokens).await?;
          bail!("Refresh failed: {}", reply.status);
      }

      let body: TokenResponse = serde_json::from_value(reply.body)
          .map_err(|_| hold_error("The refresh answer could not be read."))?;
      let tokens = ConnectionTokens {
          refresh_token: body.refresh_token,
          access_token: body.access_token,
          expires_at: issued_at + body.expires_in,
          refresh_expires_at: issued_at + body.refresh_token_expires_in,
          on_hold: false,
          hold_reason: None,
      };
      // Retry only the write. Don't refresh again.
      for attempt in 0..5 {
          if save_tokens(connection_id, &tokens).await.is_ok() {
              return Ok((tokens.access_token, tokens.expires_at));
          }
          if attempt < 4 {
              sleep(Duration::from_secs(2_u64.pow(attempt))).await;
          }
      }
      let mut error = hold_error("The refresh succeeded, but the new tokens could not be saved.");
      error.new_tokens = Some(tokens);
      Err(error.into())
  }
  ```
</CodeGroup>

### If an API key can reach the process

This section applies only to a process where `ANTHROPIC_API_KEY` might be set alongside a customer’s access token. In that process, these clients send the key instead of the token:

* the `ant` CLI
* an SDK client that reads the token from `ANTHROPIC_AUTH_TOKEN`

An SDK client that you pass the token to when you build it sends only the token. Other clients can send both the key and the token. In that case the key takes precedence, except on the Models endpoints, where the request can be refused. When a request carries the key, the Claude API authenticates it with the key, so the request isn’t limited to that customer.
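If you start the process yourself, one way to lower this risk is to leave the key out of the environment it inherits. The following is a minimal sketch, assuming the process reads the token from `ANTHROPIC_AUTH_TOKEN`. The names `environment_for_customer` and `run_for_customer` are hypothetical.

```python
import os
import subprocess
from collections.abc import Mapping


def environment_for_customer(
    base: Mapping[str, str], access_token: str
) -> dict[str, str]:
    """Hypothetical helper: copy `base`, drop the API key, and add the customer's token."""
    environment = dict(base)  # a copy, so the caller's environment doesn't change
    environment.pop("ANTHROPIC_API_KEY", None)
    # Assumption: the child process reads its token from this variable.
    environment["ANTHROPIC_AUTH_TOKEN"] = access_token
    return environment


def run_for_customer(command: list[str], access_token: str) -> int:
    """Hypothetical helper: run `command` without the API key and return its exit code."""
    environment = environment_for_customer(os.environ, access_token)
    return subprocess.run(command, env=environment, check=False).returncode
```

This removes only the inherited variable. Code inside the process can still set the key again, for example from a shell profile.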

As a guard in a process where the key might be set, send each request with the `anthropic-user-profile-id` header, `billing_policy` with `bill_to: "user_profile"`, and the `user-profiles-billing-2026-10-01` beta header. A request that goes out with the key has one of these outcomes, depending on what it carries:

* **With the header and `bill_to: "user_profile"`:** It fails, or it bills the customer the header names.
* **With the header alone, or with neither:** Anthropic bills it to you.
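Because the header alone doesn’t protect you, it can help to add all three parts of the guard in one place. `billing_policy` is a top-level field of the JSON request body, and the beta name goes in the comma-separated `anthropic-beta` header. The following is a minimal sketch, assuming that your header names are lowercase. The name `add_billing_guard` is hypothetical.

```python
from typing import Any

BILLING_BETA = "user-profiles-billing-2026-10-01"


def add_billing_guard(
    headers: dict[str, str], body: dict[str, Any], user_profile_id: str
) -> tuple[dict[str, str], dict[str, Any]]:
    """Hypothetical helper: return copies of `headers` and `body` with the guard added."""
    # Keep any beta names the request already has, and add the billing one once.
    # Assumption: header names in `headers` are lowercase.
    betas = [
        name.strip()
        for name in headers.get("anthropic-beta", "").split(",")
        if name.strip()
    ]
    if BILLING_BETA not in betas:
        betas.append(BILLING_BETA)
    guarded_headers = {
        **headers,
        "anthropic-user-profile-id": user_profile_id,
        "anthropic-beta": ",".join(betas),
    }
    # billing_policy is a top-level field of the request body.
    billing_policy = {"type": "billing_policy", "bill_to": "user_profile"}
    return guarded_headers, {**body, "billing_policy": billing_policy}
```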

### When you write each new access token to a sandbox

Your back end sends each new token to code in the sandbox, over a channel that you build. That code runs as the agent’s user and writes the token into a `credentials` directory with mode `0700`. It writes a new file with mode `0600` and renames it over the old one, so that the agent never reads a partly written file. The following function writes the file this way:

<CodeGroup exclude="shell:cURL, shell:CLI">
  <CodeGroupItem language="cURL">
    Write the file with your application’s code, running in the sandbox as the agent’s user.
  </CodeGroupItem>

  <CodeGroupItem language="CLI">
    Write the file with your application’s code, running in the sandbox as the agent’s user.
  </CodeGroupItem>

  ```python Python
  import json
  import os
  import tempfile
  from pathlib import Path


  def write_credentials_file(
      config_dir: Path, profile: str, token: str, expires_at: int
  ) -> None:
      """Run this in the sandbox, as the agent's user."""
      credentials_dir = config_dir / "credentials"
      credentials_dir.mkdir(mode=0o700, parents=True, exist_ok=True)
      body = {"type": "oauth_token", "access_token": token, "expires_at": expires_at}
      handle, temporary_path = tempfile.mkstemp(dir=credentials_dir)  # mode 0600
      with os.fdopen(handle, "w") as temporary_file:
          json.dump(body, temporary_file)
      os.replace(temporary_path, credentials_dir / f"{profile}.json")
  ```

  ```typescript TypeScript
  import * as crypto from "node:crypto";
  import { mkdir, rename, writeFile } from "node:fs/promises";
  import { join } from "node:path";

  /** Run this in the sandbox, as the agent's user. */
  async function writeCredentialsFile(
    configDir: string,
    profile: string,
    token: string,
    expiresAt: number
  ) {
    const credentialsDir = join(configDir, "credentials");
    await mkdir(credentialsDir, { mode: 0o700, recursive: true });
    const body = { type: "oauth_token", access_token: token, expires_at: expiresAt };
    const temporaryPath = join(credentialsDir, `.${crypto.randomUUID()}.tmp`);
    await writeFile(temporaryPath, JSON.stringify(body), { mode: 0o600, flag: "wx" });
    await rename(temporaryPath, join(credentialsDir, `${profile}.json`));
  }
  ```

  ```csharp C#
  using System.Text.Json;

  /// <summary>Run this in the sandbox, as the agent's user.</summary>
  static void WriteCredentialsFile(string configDir, string profile, string token, long expiresAt)
  {
      var credentialsDir = Path.Combine(configDir, "credentials");
      Directory.CreateDirectory(credentialsDir, UnixFileMode.UserRead | UnixFileMode.UserWrite | UnixFileMode.UserExecute);
      var body = new Dictionary<string, object>
      {
          ["type"] = "oauth_token",
          ["access_token"] = token,
          ["expires_at"] = expiresAt,
      };
      var temporaryPath = Path.Combine(credentialsDir, $".{Guid.NewGuid()}.tmp");
      using (var temporaryFile = new FileStream(temporaryPath, new FileStreamOptions
      {
          Mode = FileMode.CreateNew,
          Access = FileAccess.Write,
          UnixCreateMode = UnixFileMode.UserRead | UnixFileMode.UserWrite,
      }))
      {
          JsonSerializer.Serialize(temporaryFile, body);
      }
      File.Move(temporaryPath, Path.Combine(credentialsDir, $"{profile}.json"), overwrite: true);
  }
  ```

  ```go Go
  import (
  	"encoding/json"
  	"os"
  	"path/filepath"
  )

  // writeCredentialsFile runs in the sandbox, as the agent's user.
  func writeCredentialsFile(configDir, profile, token string, expiresAt int64) error {
  	credentialsDir := filepath.Join(configDir, "credentials")
  	if err := os.MkdirAll(credentialsDir, 0o700); err != nil {
  		return err
  	}
  	body, err := json.Marshal(map[string]any{"type": "oauth_token", "access_token": token, "expires_at": expiresAt})
  	if err != nil {
  		return err
  	}
  	temporaryFile, err := os.CreateTemp(credentialsDir, ".tmp-*") // mode 0600
  	if err != nil {
  		return err
  	}
  	defer os.Remove(temporaryFile.Name()) // does nothing once the rename is done
  	if _, err := temporaryFile.Write(body); err != nil {
  		temporaryFile.Close()
  		return err
  	}
  	if err := temporaryFile.Close(); err != nil {
  		return err
  	}
  	return os.Rename(temporaryFile.Name(), filepath.Join(credentialsDir, profile+".json"))
  }
  ```

  ```java Java
  import module java.base;
  import com.fasterxml.jackson.databind.ObjectMapper; // Jackson comes with the Anthropic SDK

  /** Run this in the sandbox, as the agent's user. */
  void writeCredentialsFile(Path configDir, String profile, String token, long expiresAt) throws IOException {
      var credentialsDir = Files.createDirectories(configDir.resolve("credentials"),
          PosixFilePermissions.asFileAttribute(PosixFilePermissions.fromString("rwx------")));
      var body = Map.of("type", "oauth_token", "access_token", token, "expires_at", expiresAt);
      var temporaryPath = Files.createTempFile(credentialsDir, ".", ".tmp"); // mode 0600
      Files.writeString(temporaryPath, new ObjectMapper().writeValueAsString(body));
      Files.move(temporaryPath, credentialsDir.resolve(profile + ".json"),
          StandardCopyOption.ATOMIC_MOVE, StandardCopyOption.REPLACE_EXISTING);
  }
  ```

  ```php PHP
  /** Run this in the sandbox, as the agent's user. */
  function writeCredentialsFile(string $configDir, string $profile, string $token, int $expiresAt): void
  {
      $credentialsDir = "{$configDir}/credentials";
      if (!is_dir($credentialsDir) && !mkdir($credentialsDir, 0700, recursive: true)) {
          throw new \RuntimeException("Cannot create {$credentialsDir}");
      }
      $credentials = ['type' => 'oauth_token', 'access_token' => $token, 'expires_at' => $expiresAt];
      $body = json_encode($credentials, JSON_THROW_ON_ERROR);
      $temporaryPath = tempnam($credentialsDir, '.tmp'); // mode 0600
      if ($temporaryPath === false || dirname($temporaryPath) !== realpath($credentialsDir)) {
          throw new \RuntimeException("Cannot create a file in {$credentialsDir}"); // tempnam can fall back to /tmp
      }
      $finalPath = "{$credentialsDir}/{$profile}.json";
      if (file_put_contents($temporaryPath, $body) === false || !rename($temporaryPath, $finalPath)) {
          throw new \RuntimeException("Cannot write the credentials for {$profile}");
      }
  }
  ```

  ```ruby Ruby
  require "fileutils"
  require "json"
  require "tempfile"

  # Run this in the sandbox, as the agent's user.
  def write_credentials_file(config_dir, profile, token, expires_at)
    credentials_dir = File.join(config_dir, "credentials")
    FileUtils.mkdir_p(credentials_dir, mode: 0o700)
    body = { type: "oauth_token", access_token: token, expires_at: }
    temporary_file = Tempfile.create(".tmp", credentials_dir) # mode 0600
    temporary_file.write(body.to_json)
    temporary_file.close
    File.rename(temporary_file.path, File.join(credentials_dir, "#{profile}.json"))
  end
  ```

  ```rust Rust
  use std::{fs::DirBuilder, io, os::unix::fs::DirBuilderExt, path::Path};

  use serde_json::json;
  use tempfile::NamedTempFile;

  /// Run this in the sandbox, as the agent's user.
  fn write_credentials_file(
      config_dir: &Path,
      profile: &str,
      token: &str,
      expires_at: u64,
  ) -> io::Result<()> {
      let credentials_dir = config_dir.join("credentials");
      DirBuilder::new()
          .mode(0o700)
          .recursive(true)
          .create(&credentials_dir)?;
      let body = json!({ "type": "oauth_token", "access_token": token, "expires_at": expires_at });
      let temporary_file = NamedTempFile::new_in(&credentials_dir)?; // mode 0600
      serde_json::to_writer(&temporary_file, &body)?;
      temporary_file.persist(credentials_dir.join(format!("{profile}.json")))?;
      Ok(())
  }
  ```
</CodeGroup>
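These functions set mode `0700` only when they create the directory, so a `credentials` directory that already exists keeps its mode. The following is a minimal sketch of a check you could run after a write, assuming a POSIX file system. The name `find_permission_problems` is hypothetical.

```python
import stat
from pathlib import Path


def find_permission_problems(config_dir: Path, profile: str) -> list[str]:
    """Hypothetical helper: list each path whose mode differs from the expected one.

    Assumption: a POSIX file system, with the directory and the file already written.
    """
    credentials_dir = config_dir / "credentials"
    expected_modes = {
        credentials_dir: 0o700,
        credentials_dir / f"{profile}.json": 0o600,
    }
    problems = []
    for path, expected in expected_modes.items():
        actual = stat.S_IMODE(path.stat().st_mode)  # drops the file type bits
        if actual != expected:
            problems.append(f"{path} has mode {actual:04o}, expected {expected:04o}")
    return problems
```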

Within a few minutes of a refresh, a request that carries the earlier token gets a `401`. The client can then read the file again and resend the request with the new token. With the TypeScript or C# SDK on its own, that one request fails instead. Send it once more, and the new request uses the new token. The SDK also reads the file again in the last 2 minutes before `expires_at` (the last 30 seconds in Java).
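For code that reads the credentials file itself instead of through an SDK, the read-again step could look like this minimal sketch. It assumes a `send` function of your own that makes the request with the token it’s given and returns the status code and body. The names `send`, `read_access_token`, and `send_with_current_token` are hypothetical.

```python
import json
from collections.abc import Callable
from pathlib import Path


def read_access_token(credentials_path: Path) -> str:
    """Hypothetical helper: return the token that the credentials file holds now."""
    return json.loads(credentials_path.read_text())["access_token"]


def send_with_current_token(
    credentials_path: Path, send: Callable[[str], tuple[int, bytes]]
) -> tuple[int, bytes]:
    """Hypothetical helper: send once, and resend once after a 401 if the token changed.

    Assumption: `send` takes an access token and returns (status code, body).
    """
    token = read_access_token(credentials_path)
    status, body = send(token)
    if status != 401:
        return status, body
    new_token = read_access_token(credentials_path)
    if new_token == token:
        # The file has no newer token, so return the 401 to the caller.
        return status, body
    return send(new_token)
```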

### For agents

* When you refresh, don’t send a `scope` parameter.
* For every refresh, read the client assertion again from its file.
* When you store new tokens, count their expiry times from when you sent the refresh, using `expires_in` and `refresh_token_expires_in`.
* When a suspension ends, clear `on_hold` (TypeScript, Java, PHP: `onHold`; C#, Go: `OnHold`) only if its `hold_reason` (TypeScript, Java, PHP: `holdReason`; C#, Go: `HoldReason`) is `invalid_grant`.
* When you write a sandbox’s credentials file, write a token that has more than 30 seconds left before its `expires_at`.
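The last three rules can be sketched as small functions. This is a minimal sketch, assuming times in Unix seconds and hold reasons stored as strings. `StoredTokens` is a hypothetical stand-in for your stored token record, and the function names are hypothetical too.

```python
from dataclasses import dataclass, replace
from typing import Any, Optional

MINIMUM_SECONDS_LEFT = 30


@dataclass(frozen=True)
class StoredTokens:
    """Hypothetical stand-in for the record in your secret store."""

    refresh_token: str
    access_token: str
    expires_at: int  # assumption: Unix seconds
    refresh_expires_at: int
    on_hold: bool = False
    hold_reason: Optional[str] = None  # assumption: "lost" or "invalid_grant"


def tokens_from_response(body: dict[str, Any], sent_at: int) -> StoredTokens:
    """Count both expiry times from when the refresh was sent."""
    return StoredTokens(
        refresh_token=body["refresh_token"],
        access_token=body["access_token"],
        expires_at=sent_at + body["expires_in"],
        refresh_expires_at=sent_at + body["refresh_token_expires_in"],
    )


def after_suspension_ends(tokens: StoredTokens) -> StoredTokens:
    """Clear the hold only when its reason is invalid_grant."""
    if tokens.on_hold and tokens.hold_reason == "invalid_grant":
        return replace(tokens, on_hold=False, hold_reason=None)
    return tokens


def can_write_to_sandbox(tokens: StoredTokens, now: int) -> bool:
    """True when the access token has more than 30 seconds left."""
    return tokens.expires_at - now > MINIMUM_SECONDS_LEFT
```

Counting from the send time makes the stored expiry slightly early rather than late, because the answer arrives after the refresh was sent.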

## Next steps

<CardGroup cols={2}>
  <Card title="Test and publish your app" icon="rocket" href="https://platform.claude.com/docs/en/manage-claude/oauth-apps/linked-billing/test-and-publish">
    Add test users, publish your app, and change or delete it
  </Card>

  <Card title="What your customers see" icon="browser" href="https://platform.claude.com/docs/en/manage-claude/oauth-apps/linked-billing/what-your-customers-see">
    The approval page, spend caps, and emails that your customers see, so that you can support them
  </Card>
</CardGroup>