---
title: What your customers see
url: https://platform.claude.com/docs/en/manage-claude/oauth-apps/linked-billing/what-your-customers-see
description: "Explain Linked billing to your customers: the approval page, their spend cap for your app, how a connection ends, and the emails they get."
featureMetadata:
  status: beta
  betaHeader: user-profiles-billing-2026-10-01
  supportedModels:
    - claude-fable-5-2
    - claude-mythos-5-2
    - claude-fable-5-1
    - claude-mythos-5-1
    - claude-fable-5
    - claude-mythos-5
    - claude-mythos-preview
    - claude-opus-5-6
    - claude-opus-5-5
    - claude-opus-5
    - claude-sonnet-5-6
    - claude-sonnet-5-5
    - claude-sonnet-5
    - claude-haiku-5-5
    - claude-haiku-4-5-20251001
    - claude-opus-4-8
    - claude-opus-4-7
    - claude-opus-4-6
    - claude-sonnet-4-6
    - claude-opus-4-5-20251101
  supportedPlatforms:
    Claude API:
      availability: beta
      note: Only requests that send `billing_policy` need the beta header.
---

<Warning>
  Claude Platform OAuth is a Beta Service: prerelease software provided under your agreement with Anthropic, such as the [Commercial Terms of Service](https://www.anthropic.com/legal/commercial-terms), and the [Service Specific Terms](https://www.anthropic.com/legal/service-specific-terms). Endpoints, parameters, and behavior can change during the beta. It might not be suitable for production use.
</Warning>

With [Linked billing](https://platform.claude.com/docs/en/manage-claude/oauth-apps/linked-billing), your customers approve your app, set any [spend cap](https://platform.claude.com/docs/en/manage-claude/oauth-apps/linked-billing/what-your-customers-see#spend-caps) for it, and unlink it on Anthropic’s pages, not in your product. Anthropic also sends them emails. Your product and support teams can use this page to explain Linked billing to customers. Your engineers can use it to plan for what your app can’t see.

## How it works

Suppose an Admin at Acme approves your app on Claude’s approval page and sets a monthly spend cap of $200 USD for it. Later, Acme can change the cap or unlink your app on its [Linked platforms](https://platform.claude.com/keys/linked-platforms) page. Anthropic emails Acme’s Admin and Billing members when the connection is made and when Acme unlinks your app. It also emails them when spend reaches 80 percent of the cap ($160 USD) and again when it reaches the cap.

### Approving your app

The approval page is on `auth.claude.com`. It uses whichever Claude account is signed in to the browser and offers only that account’s Claude organizations. The person who approves needs the Admin or Billing role in the organization that they link. Every screen displays your app’s name and has a **Cancel** button. The person goes through these screens:

| Screen | What the person does |
| ----- | ----- |
| **Select an organization** | Selects the Claude organization to link |
| **How it works** | Reads that the organization pays for this usage at its own rates and clicks **Continue** |
| **Set a monthly spend limit** | Enters your app’s spend cap in whole US dollars or clicks **Continue without a limit** and confirms |
| The last screen | Reviews what your app can do, including the cap, and clicks **Link and authorize** |

The approval page skips the **Select an organization** screen if the person belongs to only one Claude Platform organization. An organization that has only a Claude subscription doesn’t count as a Claude Platform organization. A person who belongs to several can see the screen even when only one of those organizations can link. In that case, the screen also lists the organizations that can’t link.
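
To help a support team predict whether a customer sees that screen, the skip rule can be sketched as follows. The `Org` type, its fields, and `skips_org_selection` are hypothetical names for illustration, not API objects.

```python
from dataclasses import dataclass


@dataclass(frozen=True)
class Org:
    """Hypothetical model of an organization, not an API object."""

    name: str
    is_platform_org: bool  # False for an organization with only a Claude subscription
    can_link: bool


def skips_org_selection(orgs: list[Org]) -> bool:
    # Only Claude Platform organizations count, whether or not they can link.
    return sum(org.is_platform_org for org in orgs) == 1


acme = Org("Acme", is_platform_org=True, can_link=True)
side_project = Org("Side project", is_platform_org=True, can_link=False)
subscription_only = Org("Team plan", is_platform_org=False, can_link=False)

print(skips_org_selection([acme, subscription_only]))  # True
print(skips_org_selection([acme, side_project]))  # False
```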

On the **Set a monthly spend limit** screen, the amount field starts empty. **Continue without a limit** saves no new cap, so a cap that the customer saved earlier for your app still applies. If there’s no saved cap, the customer’s [default cap](https://platform.claude.com/docs/en/manage-claude/oauth-apps/linked-billing/what-your-customers-see#spend-caps) applies, if they set one. Until your app is live, other rules apply: see [Caps while testing](https://platform.claude.com/docs/en/manage-claude/oauth-apps/linked-billing/test-and-publish#caps-while-testing).
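
Because **Continue without a limit** doesn’t always mean that no cap applies, the order of precedence for a live app is worth spelling out. This is a minimal sketch with a hypothetical `cap_after_approval` function. It assumes that a newly entered amount replaces a saved cap. Your app can’t read these values, so treat it as an explanation, not as code to run against the API.

```python
from typing import Optional


def cap_after_approval(
    entered: Optional[int],
    saved: Optional[int],
    default: Optional[int],
) -> Optional[int]:
    """Hypothetical helper. Amounts are whole US dollars, and None means not set."""
    # Assumption: a newly entered amount replaces a cap saved earlier.
    for cap in (entered, saved, default):
        # Compare with None, because a $0 cap is a real cap.
        if cap is not None:
            return cap
    return None  # No cap applies to the app


# The customer clicks "Continue without a limit" but saved $200 earlier.
print(cap_after_approval(entered=None, saved=200, default=50))  # 200
```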

After **Link and authorize**, the browser goes back to your app with no confirmation screen.

In these cases, the approval goes differently:

* **The wrong account is signed in:** For example, the person might be signed in with a personal account instead of a work account. The page displays which account is signed in and lets the person switch. Your app can’t choose the account: the OpenID Connect parameters `prompt=select_account` and `login_hint` don’t change it. The page can also ask a signed-in person to sign in again.
* **The account belongs to no Claude Platform organization:** The page offers **Set up Claude Platform**, which opens the Claude Console to create an organization and then returns to the approval. Until that organization has billing set up, requests billed to it get [`user_profile_not_billable`](https://platform.claude.com/docs/en/manage-claude/oauth-apps/linked-billing/errors#user-profile-not-billable).
* **The person has no organization that they can link:** They don’t have the Admin or Billing role in any Claude organization that’s [eligible to link](https://platform.claude.com/docs/en/manage-claude/oauth-apps/linked-billing#eligible-customers), so the page has no organization to offer. If they go back to your app, it receives the `access_denied` error. For its other causes, see [`access_denied` in Linked billing errors](https://platform.claude.com/docs/en/manage-claude/oauth-apps/linked-billing/errors#access-denied).
* **The person clicks Cancel:** No connection is made. When the browser comes back, your app receives `access_denied`.
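
Several of these cases reach your app as the same `access_denied` error, so your redirect handler can’t assume that the person clicked **Cancel**. This minimal sketch reads the authorization code redirect, with `state`, `iss`, and `code` or `error` in the query string. The `read_callback` function and the example URL are hypothetical.

```python
import hmac
from typing import Optional
from urllib.parse import parse_qs, urlsplit


def read_callback(url: str, expected_state: str) -> tuple[str, Optional[str]]:
    """Hypothetical helper that returns an outcome and its detail."""
    # Query parameters on the redirect: state, iss, and code or error.
    params = parse_qs(urlsplit(url).query)
    state = params.get("state", [""])[0]
    if not hmac.compare_digest(state.encode(), expected_state.encode()):
        return "invalid_state", None
    if params.get("iss", [""])[0] != "https://identity.anthropic.com/users":
        return "invalid_iss", None

    error = params.get("error", [None])[0]
    if error == "access_denied":
        # Could be Cancel, a missing role, or another cause, so keep the message general.
        return "not_linked", error
    if error is not None:
        return "error", error

    code = params.get("code", [None])[0]
    if code is None:
        return "error", "missing_code"
    return "approved", code


# Hypothetical redirect URL for illustration.
outcome = read_callback(
    "https://app.example.com/callback?error=access_denied&state=abc&iss=https%3A%2F%2Fidentity.anthropic.com%2Fusers",
    "abc",
)
print(outcome)  # ('not_linked', 'access_denied')
```

For `not_linked`, a message that mentions both possibilities, such as a canceled approval or a missing Admin or Billing role, helps the person decide what to try next.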

### After linking

The connection belongs to the customer’s whole Claude organization, not to the person who approved it, so it stays in place if that person leaves. The customer manages it on the [Linked platforms](https://platform.claude.com/keys/linked-platforms) page in their Claude Console. There, a member with the Admin or Billing role can see what your app has cost this month and set a spend cap for it. To unlink your app, they click it, click **Unlink**, and confirm in the dialog box.

A connection can end in the following ways. Only some of them send an email to the customer’s Admin and Billing members:

| How the connection ends | Email to the customer |
| ----- | ----- |
| The customer unlinks your app | Yes, without naming who unlinked it |
| Your back end ends the connection through the API | Yes |
| An Admin of your organization unlinks the customer in the Console | No |
| Your back end [reuses a refresh token](https://platform.claude.com/docs/en/manage-claude/oauth-apps/linked-billing/credential-for-each-customer#if-a-refresh-fails) more than 30 seconds after its first use | No |
| You remove the test user who approved it from your app’s **Test users** list | No |
| The customer approves again with other scopes, which replaces the connection with a new one, so the customer stays linked | No |
| You [delete your app](https://platform.claude.com/docs/en/manage-claude/oauth-apps/linked-billing/test-and-publish#delete-the-app), which ends every connection at once | No |
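
Reusing a refresh token more than 30 seconds after its first use ends the connection with no email, so it helps to make sure that only one worker refreshes a customer’s token. One way to do that is sketched here, assuming that each refresh returns a new refresh token. `CustomerTokens` and the `refresh` callback are hypothetical stand-ins for your own storage and token request.

```python
import threading
from typing import Callable


class CustomerTokens:
    """Hypothetical holder for one customer's tokens."""

    def __init__(
        self,
        access_token: str,
        refresh_token: str,
        refresh: Callable[[str], tuple[str, str]],
    ) -> None:
        self.access_token = access_token
        self._refresh_token = refresh_token
        # Hypothetical callback. Assumption: it returns (new access token, new refresh token).
        self._refresh = refresh
        self._lock = threading.Lock()

    def refresh_once(self, stale_access_token: str) -> str:
        with self._lock:
            # Another thread already replaced the stale token, so reuse its result.
            if self.access_token != stale_access_token:
                return self.access_token
            self.access_token, self._refresh_token = self._refresh(self._refresh_token)
            return self.access_token


used_refresh_tokens: list[str] = []


def fake_refresh(refresh_token: str) -> tuple[str, str]:
    # Records each use instead of calling a token endpoint.
    used_refresh_tokens.append(refresh_token)
    return "access-2", "refresh-2"


tokens = CustomerTokens("access-1", "refresh-1", fake_refresh)
threads = [threading.Thread(target=tokens.refresh_once, args=("access-1",)) for _ in range(5)]
for thread in threads:
    thread.start()
for thread in threads:
    thread.join()
print(used_refresh_tokens)  # ['refresh-1']
```

The lock covers only one process. A back end with several processes would need a shared lock, such as a database row lock.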

If your app still exists and no new connection replaces the ended one, requests billed to that customer typically start being refused within about 10 seconds. The error is [`user_profile_billing_not_authorized`](https://platform.claude.com/docs/en/manage-claude/oauth-apps/linked-billing/errors#user-profile-billing-not-authorized). A request made with the ended connection’s access token can get a [`401 authentication_error`](https://platform.claude.com/docs/en/manage-claude/oauth-apps/linked-billing/errors#authentication-error) instead. The customer’s profile reads **Unlinked** on your User profiles page, and you can [link them again with the same profile](https://platform.claude.com/docs/en/manage-claude/oauth-apps/linked-billing/manage-customers#link-a-customer-again).
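
An ended connection can show up as either error, so a back end might treat both as a reason to check the link status. In this sketch, `may_be_unlinked` is a hypothetical helper, and it assumes that you already extracted the HTTP status and the error name from the response.

```python
def may_be_unlinked(status: int, error_name: str) -> bool:
    """Hypothetical check. Assumption: the caller extracted both values from the response."""
    if error_name == "user_profile_billing_not_authorized":
        return True
    # A 401 can have other causes, so treat it as a hint and not as proof.
    return status == 401 and error_name == "authentication_error"


print(may_be_unlinked(401, "authentication_error"))  # True
```

When it returns `True`, confirm the customer’s link status before you ask them to link again.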

### Spend caps

Your app’s spend cap is an amount in US dollars that limits what your app can bill a customer each month. The approval page labels it a monthly spend limit. Two other settings are easy to confuse with it:

* **The organization’s Monthly spend limit:** It limits all of the organization’s usage and is set under [Spend limits](https://platform.claude.com/spending/spend-limits). Your app’s cap can be higher than it.
* **The customer’s default cap:** It applies in full to each linked app that has no cap of its own.
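
The default cap isn’t split between apps. This small sketch, with hypothetical app names and amounts, shows that each app without its own cap gets the whole default, so the caps can add up to more than the organization’s limit.

```python
from typing import Optional


def caps_by_app(
    own_caps: dict[str, Optional[int]],
    default_cap: Optional[int],
) -> dict[str, Optional[int]]:
    """Hypothetical helper. None means that no cap is set."""
    # Each app without its own cap gets the full default, not a share of it.
    return {
        app: default_cap if cap is None else cap
        for app, cap in own_caps.items()
    }


# Hypothetical apps and amounts in US dollars.
caps = caps_by_app({"app_a": 500, "app_b": None, "app_c": None}, default_cap=100)
org_monthly_limit = 400

print(caps)  # {'app_a': 500, 'app_b': 100, 'app_c': 100}
print(sum(caps.values()) > org_monthly_limit)  # True
```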

Your app’s cap or the organization’s limit can refuse the requests that you bill to the customer, with the [`linked_organization_spend_limit_reached`](https://platform.claude.com/docs/en/manage-claude/oauth-apps/linked-billing/errors#linked-organization-spend-limit-reached) error. So can a lack of [credit that can pay](https://platform.claude.com/docs/en/manage-claude/oauth-apps/linked-billing#which-credits-can-pay). The error doesn’t say which. Your app’s cap works this way:

* Refusals last until 00:00 UTC on the first day of the next month or until the customer raises or removes the cap.
* The cap counts token costs and web search fees at list prices, before any negotiated discount. The customer’s bill can therefore differ from what the cap counts, and a customer with a discount can reach the cap while their bill is still below it.
* The request that crosses the cap is still served, and requests already running finish. The total can therefore end up above the cap, and the overage is larger when many requests run at once.
* A change to the cap takes about a minute to apply. The smallest cap is $0 USD, which refuses every request. The Console takes whole dollars and has no practical maximum once your app is live.
* Anthropic emails the customer’s Admin and Billing members at 80 percent of the cap and again at the cap, except for a $0 USD cap.
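
These rules can be sketched with a simplified model that serves requests one at a time. It assumes that a request is refused once counted spend is at or above the cap. The function names, the $30 USD request cost, and the 10 percent discount are hypothetical, and the model isn’t Anthropic’s implementation.

```python
from datetime import datetime, timezone
from decimal import Decimal


def serve_in_order(cap: Decimal, list_costs: list[Decimal]) -> tuple[int, Decimal]:
    """Hypothetical model: returns requests served and spend counted at list prices."""
    served, counted = 0, Decimal("0")
    for cost in list_costs:
        # Assumption: refuse at or above the cap. A $0 cap refuses every request.
        if counted >= cap:
            break
        # The request that crosses the cap is still served in full.
        counted += cost
        served += 1
    return served, counted


def refusals_end_by(now: datetime) -> datetime:
    """Returns 00:00 UTC on the first day of the next month."""
    now = now.astimezone(timezone.utc)
    if now.month == 12:
        return datetime(now.year + 1, 1, 1, tzinfo=timezone.utc)
    return datetime(now.year, now.month + 1, 1, tzinfo=timezone.utc)


# Hypothetical amounts: a $200 cap, ten $30 requests, and a 10 percent discount.
served, counted = serve_in_order(Decimal("200"), [Decimal("30")] * 10)
billed = counted * Decimal("0.9")
print(served, counted, billed)  # 7 210 189.0
```

In this example, the cap counts $210 USD, which is above the $200 USD cap, while the discounted bill is $189 USD, which is below it.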

On the Linked platforms page, a member with the Admin or Billing role manages caps:

* **Set or change your app’s cap:** Click your app, then **Set spend cap** or **Edit spend cap**.
* **Set a default cap:** Under **Default spend cap**, click **Set default** or **Edit**.
* **Remove your app’s cap:** Click your app, then **Edit spend cap**, and then **Remove cap**. Your app then uses the default cap if one is set, and otherwise has no cap.

### Emails

Anthropic emails the customer at these times:

* When linking completes
* When a connection ends in one of the [ways that send email](https://platform.claude.com/docs/en/manage-claude/oauth-apps/linked-billing/what-your-customers-see#after-linking)
* When spend reaches [80 percent of a cap and again at the cap](https://platform.claude.com/docs/en/manage-claude/oauth-apps/linked-billing/what-your-customers-see#spend-caps)

Emails about linking and unlinking include a link to the customer’s Linked platforms page. Some organizations get no emails at all.

Whether linking sends an email depends on the code exchange and on whether the customer is already linked:

| Event | Email to the customer |
| ----- | ----- |
| Your back end exchanges the code after the customer approves | Yes |
| The customer approves, but your back end never exchanges the code | No |
| The customer approves again while still linked | No |

## Decide how to keep customers informed

Your app can’t see some of what the customer sees, so plan what your product tells them:

* **Unlinks:** Anthropic doesn’t tell you when a customer unlinks: you get no webhook event and no email. [Decide how often to check](https://platform.claude.com/docs/en/manage-claude/oauth-apps/linked-billing/manage-customers#decide-how-often-to-check-link-status) whether customers are still linked.
* **Caps:** You can’t see a customer’s cap or how much of it they’ve used. When requests are refused with `linked_organization_spend_limit_reached`, ask the customer to check their cap for your app, their organization’s **Monthly spend limit**, and their credit.
* **Emails:** Anthropic doesn’t guarantee that an email is sent or delivered. Tell the customer yourself whenever you unlink them, and don’t rely on email to tell them that they’re linked.
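
One way to plan for the cap and email cases is to keep your own customer messages next to the code that triggers them. In this minimal sketch, the message text, the function names, and the `end_connection` and `notify` callbacks are hypothetical stand-ins for your own code.

```python
from typing import Callable, Optional


def message_for_refusal(error_name: str, app_name: str) -> Optional[str]:
    """Hypothetical helper that returns text to show the customer, if any."""
    if error_name == "linked_organization_spend_limit_reached":
        # The error does not say which cause applies, so name all three.
        return (
            f"Check your spend cap for {app_name}, your Monthly spend limit, "
            "and your credit in the Claude Console."
        )
    return None


def unlink_and_notify(
    customer_id: str,
    app_name: str,
    end_connection: Callable[[str], None],  # Hypothetical: ends the connection
    notify: Callable[[str, str], None],  # Hypothetical: your own email or in-app notice
) -> None:
    end_connection(customer_id)
    # Send your own notice, because delivery of Anthropic email is not guaranteed.
    notify(customer_id, f"Your Claude organization is no longer linked to {app_name}.")


events: list[str] = []
unlink_and_notify(
    "acme",
    "Example App",
    end_connection=lambda customer: events.append(f"ended:{customer}"),
    notify=lambda customer, text: events.append(f"notified:{customer}"),
)
print(events)  # ['ended:acme', 'notified:acme']
```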

## Next steps

<CardGroup cols={2}>
  <Card title="Link your Claude organization button" icon="code" href="https://platform.claude.com/docs/en/manage-claude/oauth-apps/buttons#linked-billing">
    The button’s HTML, CSS, colors, and logo
  </Card>

  <Card title="Link and bill a customer" icon="link" href="https://platform.claude.com/docs/en/manage-claude/oauth-apps/linked-billing/link-and-bill-a-customer">
    Link a customer and bill requests to them, starting with a test customer
  </Card>
</CardGroup>
