---
title: How to sign users in
url: https://platform.claude.com/docs/en/manage-claude/oauth-apps/sign-in-with-claude-flow
description: Add the code that signs users in to your application with Claude.
---

<Warning>
  Signing in with Claude is a Beta Service: prerelease software provided under your agreement with Anthropic, such as the [Commercial Terms of Service](https://www.anthropic.com/legal/commercial-terms), and the [Service Specific Terms](https://www.anthropic.com/legal/service-specific-terms). Endpoints, parameters, and behavior can change during the beta. It might not be suitable for production use.
</Warning>

To [sign users in with Claude](https://platform.claude.com/docs/en/manage-claude/oauth-apps/sign-in-with-claude), your back end completes five steps each time a user clicks your sign-in button.

<Frame>
  ![Sequence diagram of Steps 1 to 5: sign-in with PKCE, from the click to linking the account](https://platform.claude.com/docs/images/oauth-apps-sign-in-flow.svg)

  * Participants
    * Browser
    * Your back end
    * auth.claude.com
  * Steps, in order
    * Click the sign-in button
      * From the browser to your back end
    * Step 1
      * Redirect with a code challenge
      * Reply from your back end to the browser
    * Sign in to Claude and approve the app
      * From the browser to auth.claude.com
    * Redirect with the code, state, and iss
      * Reply from auth.claude.com to the browser
    * Deliver the callback
      * From the browser to your back end
    * Step 2
      * Note on your back end
      * Check state and iss
    * Step 3
      * Send the code and code verifier
      * From your back end to auth.claude.com
    * Return the ID token
      * Reply from auth.claude.com to your back end
    * Steps 4 and 5
      * Note on your back end
      * Validate the ID token, then create or link the account
</Frame>

## Before you begin

First, [set up your sign-in app](https://platform.claude.com/docs/en/manage-claude/oauth-apps/sign-in-with-claude-setup) to get your app’s client ID.

The examples authenticate with a client assertion: a short-lived JSON Web Token (JWT) that your identity provider issues. Its `aud` claim must match the **Expected audience** on your app’s **Client authentication** tab.

For where the JWT comes from on your platform, see [Identity providers](https://platform.claude.com/docs/en/manage-claude/workload-identity-federation#identity-providers). Set the `CLIENT_ASSERTION_FILE` environment variable to the path of the file that holds it.
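
To catch a wrong audience before you send a request, you can read the `aud` claim from the JWT locally. This is a minimal debugging sketch, and both function names are hypothetical. It decodes the payload without verifying the signature, so don’t use it to trust a token. It accepts `aud` as a string or a list because the JWT standard allows both.

```python
import base64
import json


# Hypothetical helper, for debugging only: it does NOT verify the signature.
def unverified_claims(jwt: str) -> dict:
    payload = jwt.strip().split(".")[1]  # a signed JWT is header.payload.signature
    payload += "=" * (-len(payload) % 4)  # restore the base64 padding that JWTs drop
    return json.loads(base64.urlsafe_b64decode(payload))


# Hypothetical helper: True if the token names the expected audience.
def has_audience(jwt: str, expected_audience: str) -> bool:
    aud = unverified_claims(jwt).get("aud", [])
    # The JWT standard allows aud to be a single string or a list
    audiences = [aud] if isinstance(aud, str) else aud
    return expected_audience in audiences
```

Pass it the contents of the file and the **Expected audience** value from the **Client authentication** tab.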

A public client has no client assertion (see [Choose a client type](https://platform.claude.com/docs/en/manage-claude/oauth-apps/sign-in-with-claude-setup#choose-a-client-type)). For a public client, leave out the function that reads the file, and omit the `client_assertion_type` and `client_assertion` fields. An app with a [client secret](https://platform.claude.com/docs/en/manage-claude/oauth-apps/sign-in-with-claude-setup#use-a-client-secret) sends `client_secret` in place of those two fields.
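
The three cases differ only in which fields join the request body. This is a minimal sketch of that choice. The function name, the `method` labels, and the `CLIENT_SECRET` environment variable are hypothetical.

```python
import os
from pathlib import Path

JWT_BEARER = "urn:ietf:params:oauth:client-assertion-type:jwt-bearer"


# Hypothetical helper: the authentication fields to merge into a request body.
def client_auth_fields(method: str) -> dict:
    if method == "assertion":
        # Read the file on every call because it rotates
        jwt = Path(os.environ["CLIENT_ASSERTION_FILE"]).read_text().strip()
        return {"client_assertion_type": JWT_BEARER, "client_assertion": jwt}
    if method == "secret":
        # Assumption: the secret is in a CLIENT_SECRET environment variable
        return {"client_secret": os.environ["CLIENT_SECRET"]}
    if method == "public":
        return {}  # no assertion and no secret
    raise ValueError(f"unknown method: {method}")
```

You can then build a body such as `{"client_id": client_id, **client_auth_fields("secret")}` without changing the rest of the request.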

No SDK covers `auth.claude.com`, so the examples call it directly over HTTPS. Every example in a language builds on this shared setup code. It holds your app’s client ID and redirect URI, a function that returns the client assertion, and any helpers:

<CodeGroup exclude="shell:cURL, shell:CLI">
  <CodeGroupItem language="cURL">
    In each request, replace the client ID and redirect URI with your app’s values. Replace `YOUR_CLIENT_ASSERTION_JWT` with the JWT.
  </CodeGroupItem>

  <CodeGroupItem language="CLI">
    The `ant` CLI has no command for `auth.claude.com`. Send the requests with cURL or in your application’s language.
  </CodeGroupItem>

  ```python Python
  # Needs httpx and authlib
  import os
  import secrets
  from pathlib import Path
  from urllib.parse import urlencode

  import httpx
  from authlib.oauth2.rfc7636 import create_s256_code_challenge

  AUTH = "https://auth.claude.com"
  # Copy from platform.claude.com after you register your OAuth app.
  CLIENT_ID = "clid_01ABcDeFgHiJkLmNoPqRsTuV"
  REDIRECT_URI = "https://app.example.com/claude/callback"
  JWT_BEARER = "urn:ietf:params:oauth:client-assertion-type:jwt-bearer"


  # Client assertion for auth.claude.com: a JWT from your identity provider,
  # read fresh on every call because the file rotates. Its aud must be the
  # expected audience on the app's Client authentication tab.
  def client_assertion() -> str:
      return Path(os.environ["CLIENT_ASSERTION_FILE"]).read_text().strip()
  ```

  ```typescript TypeScript
  import { createHash, randomBytes, timingSafeEqual } from "node:crypto";
  import { readFile } from "node:fs/promises";

  const AUTH = "https://auth.claude.com";
  // Copy from platform.claude.com after you register your OAuth app.
  const CLIENT_ID = "clid_01ABcDeFgHiJkLmNoPqRsTuV";
  const REDIRECT_URI = "https://app.example.com/claude/callback";
  const JWT_BEARER = "urn:ietf:params:oauth:client-assertion-type:jwt-bearer";

  // Client assertion for auth.claude.com: a JWT from your identity provider,
  // read fresh on every call because the file rotates. Its aud must be the
  // expected audience on the app's Client authentication tab.
  async function clientAssertion() {
    const jwt = await readFile(process.env.CLIENT_ASSERTION_FILE!, "utf8");
    return jwt.trim();
  }

  async function postJson(path: string, body: Record<string, string>) {
    const response = await fetch(`${AUTH}${path}`, {
      method: "POST",
      redirect: "error", // never send the client assertion on to another address
      signal: AbortSignal.timeout(10_000),
      headers: { "content-type": "application/json" },
      body: JSON.stringify(body)
    });
    if (!response.ok) {
      throw new Error(`Request failed: ${response.status} ${await response.text()}`);
    }
    return (await response.json()) as Record<string, unknown>;
  }
  ```

  ```csharp C#
  // Needs .NET 9 or later (for Base64Url) with implicit usings enabled
  using System.Buffers.Text;
  using System.Net.Http.Json;
  using System.Security.Cryptography;
  using System.Text;
  using System.Text.Json;

  const string Auth = "https://auth.claude.com";
  // Copy from platform.claude.com after you register your OAuth app.
  const string ClientId = "clid_01ABcDeFgHiJkLmNoPqRsTuV";
  const string RedirectUri = "https://app.example.com/claude/callback";
  const string JwtBearer = "urn:ietf:params:oauth:client-assertion-type:jwt-bearer";
  // Never send the client assertion on to another address
  using var http = new HttpClient(new HttpClientHandler { AllowAutoRedirect = false })
  {
      Timeout = TimeSpan.FromSeconds(10),
  };

  // Client assertion for auth.claude.com: a JWT from your identity provider,
  // read fresh on every call because the file rotates. Its aud must be the
  // expected audience on the app's Client authentication tab.
  async Task<string> ClientAssertion()
  {
      var file = Environment.GetEnvironmentVariable("CLIENT_ASSERTION_FILE")!;
      return (await File.ReadAllTextAsync(file)).Trim();
  }

  string RandomValue(int size) => Base64Url.EncodeToString(RandomNumberGenerator.GetBytes(size));

  string CodeChallenge(string codeVerifier) =>
      Base64Url.EncodeToString(SHA256.HashData(Encoding.ASCII.GetBytes(codeVerifier)));

  string AuthorizeEndpoint(Dictionary<string, string> query)
  {
      var pairs = query.Select(pair => $"{pair.Key}={Uri.EscapeDataString(pair.Value)}");
      return $"{Auth}/oauth/authorize?{string.Join("&", pairs)}";
  }

  async Task<JsonElement> PostJson(string path, Dictionary<string, string> body)
  {
      using var response = await http.PostAsJsonAsync($"{Auth}{path}", body);
      if (!response.IsSuccessStatusCode)
      {
          var details = await response.Content.ReadAsStringAsync();
          throw new HttpRequestException($"Request failed: {(int)response.StatusCode} {details}");
      }
      return await response.Content.ReadFromJsonAsync<JsonElement>();
  }
  ```

  ```go Go
  // Needs Go 1.24 or later (for rand.Text)
  package main

  import (
  	"bytes"
  	"crypto/rand"
  	"crypto/sha256"
  	"crypto/subtle"
  	"encoding/base64"
  	"encoding/json"
  	"errors"
  	"fmt"
  	"io"
  	"net/http"
  	"net/url"
  	"os"
  	"strings"
  	"time"
  )

  const (
  	auth = "https://auth.claude.com"
  	// Copy from platform.claude.com after you register your OAuth app.
  	clientID    = "clid_01ABcDeFgHiJkLmNoPqRsTuV"
  	redirectURI = "https://app.example.com/claude/callback"
  	jwtBearer   = "urn:ietf:params:oauth:client-assertion-type:jwt-bearer"
  )

  var httpClient = &http.Client{
  	Timeout: 10 * time.Second,
  	// A new connection for each request, so a dropped one can't fail later sign-ins
  	Transport: &http.Transport{Proxy: http.ProxyFromEnvironment, DisableKeepAlives: true},
  	// Never send the client assertion on to another address
  	CheckRedirect: func(*http.Request, []*http.Request) error { return http.ErrUseLastResponse },
  }

  // The values of one sign-in
  type signIn struct{ State, Nonce, CodeVerifier, AuthorizeURL, RequestURI string }

  // Client assertion for auth.claude.com: a JWT from your identity provider,
  // read fresh on every call because the file rotates. Its aud must be the
  // expected audience on the app's Client authentication tab.
  func clientAssertion() (string, error) {
  	jwt, err := os.ReadFile(os.Getenv("CLIENT_ASSERTION_FILE"))
  	return strings.TrimSpace(string(jwt)), err
  }

  func codeChallenge(codeVerifier string) string {
  	digest := sha256.Sum256([]byte(codeVerifier))
  	return base64.RawURLEncoding.EncodeToString(digest[:])
  }

  func postJSON(path string, body map[string]string, result any) error {
  	payload, err := json.Marshal(body)
  	if err != nil {
  		return err
  	}
  	response, err := httpClient.Post(auth+path, "application/json", bytes.NewReader(payload))
  	if err != nil {
  		return err
  	}
  	defer response.Body.Close()
  	if response.StatusCode/100 != 2 {
  		details, _ := io.ReadAll(response.Body)
  		return fmt.Errorf("request failed: %d %s", response.StatusCode, details)
  	}
  	return json.NewDecoder(response.Body).Decode(result)
  }
  ```

  ```java Java
  // Needs Java 25 or later (for module imports and compact source files)
  import module java.base;
  import module java.net.http;
  import com.fasterxml.jackson.databind.JsonNode;
  import com.fasterxml.jackson.databind.ObjectMapper; // Jackson comes with the Anthropic SDK

  static final String AUTH = "https://auth.claude.com";
  // Copy from platform.claude.com after you register your OAuth app.
  static final String CLIENT_ID = "clid_01ABcDeFgHiJkLmNoPqRsTuV";
  static final String REDIRECT_URI = "https://app.example.com/claude/callback";
  static final String JWT_BEARER = "urn:ietf:params:oauth:client-assertion-type:jwt-bearer";
  static final Base64.Encoder BASE64_URL = Base64.getUrlEncoder().withoutPadding();
  final ObjectMapper mapper = new ObjectMapper();

  // Client assertion for auth.claude.com: a JWT from your identity provider,
  // read fresh on every call because the file rotates. Its aud must be the
  // expected audience on the app's Client authentication tab.
  String clientAssertion() throws IOException {
      return Files.readString(Path.of(System.getenv("CLIENT_ASSERTION_FILE"))).strip();
  }

  String randomValue(int size) {
      var bytes = new byte[size];
      new SecureRandom().nextBytes(bytes);
      return BASE64_URL.encodeToString(bytes);
  }

  String codeChallenge(String codeVerifier) throws NoSuchAlgorithmException {
      var digest = MessageDigest.getInstance("SHA-256")
          .digest(codeVerifier.getBytes(StandardCharsets.US_ASCII));
      return BASE64_URL.encodeToString(digest);
  }

  String authorizeEndpoint(Map<String, String> query) {
      return query.entrySet().stream()
          .map(pair -> pair.getKey() + "="
              + URLEncoder.encode(pair.getValue(), StandardCharsets.UTF_8))
          .collect(Collectors.joining("&", AUTH + "/oauth/authorize?", ""));
  }

  JsonNode postJson(String path, Map<String, String> body) throws Exception {
      var request = HttpRequest.newBuilder(URI.create(AUTH + path))
          .header("content-type", "application/json")
          .POST(HttpRequest.BodyPublishers.ofString(mapper.writeValueAsString(body)))
          .build();
      // A new connection for each request, so a dropped one can't fail later sign-ins
      var http = HttpClient.newHttpClient();
      try {
          var response = http.sendAsync(request, HttpResponse.BodyHandlers.ofString())
              .get(10, TimeUnit.SECONDS); // the limit covers the response body too
          if (response.statusCode() / 100 != 2) {
              throw new IOException("Request failed: " + response.statusCode() + " " + response.body());
          }
          return mapper.readTree(response.body());
      } finally {
          http.shutdownNow();
      }
  }
  ```

  ```php PHP
  // Needs PHP 8.4 or later (for http_get_last_response_headers)
  const AUTH = 'https://auth.claude.com';
  // Copy from platform.claude.com after you register your OAuth app.
  const CLIENT_ID = 'clid_01ABcDeFgHiJkLmNoPqRsTuV';
  const REDIRECT_URI = 'https://app.example.com/claude/callback';
  const JWT_BEARER = 'urn:ietf:params:oauth:client-assertion-type:jwt-bearer';

  // Client assertion for auth.claude.com: a JWT from your identity provider,
  // read fresh on every call because the file rotates. Its aud must be the
  // expected audience on the app's Client authentication tab.
  function clientAssertion(): string
  {
      $jwt = file_get_contents((string) getenv('CLIENT_ASSERTION_FILE'))
          ?: throw new \RuntimeException('Cannot read the client assertion file');

      return trim($jwt);
  }

  function base64Url(string $bytes): string
  {
      return rtrim(strtr(base64_encode($bytes), '+/', '-_'), '=');
  }

  /** @param array<string, string> $body */
  function postJson(string $path, array $body): mixed
  {
      $context = stream_context_create(['http' => [
          'method' => 'POST',
          'header' => 'content-type: application/json',
          'content' => json_encode($body, JSON_THROW_ON_ERROR),
          'timeout' => 10,
          'follow_location' => 0, // never send the client assertion on to another address
          'ignore_errors' => true, // keep the body of an error response
      ]]);
      $response = file_get_contents(AUTH . $path, context: $context);
      $status = http_get_last_response_headers()[0] ?? '';
      if ($response === false || !preg_match('{^HTTP/\S+ 2}', $status)) {
          throw new \RuntimeException("Request failed: {$status} {$response}");
      }

      return json_decode($response, associative: true, flags: JSON_THROW_ON_ERROR);
  }
  ```

  ```ruby Ruby
  # Needs Ruby 3.1 or later (for the shorthand hash syntax in Step 1)
  require "digest"
  require "json"
  require "net/http"
  require "openssl"
  require "securerandom"

  AUTH = "https://auth.claude.com"
  # Copy from platform.claude.com after you register your OAuth app.
  CLIENT_ID = "clid_01ABcDeFgHiJkLmNoPqRsTuV"
  REDIRECT_URI = "https://app.example.com/claude/callback"
  JWT_BEARER = "urn:ietf:params:oauth:client-assertion-type:jwt-bearer"

  # Client assertion for auth.claude.com: a JWT from your identity provider,
  # read fresh on every call because the file rotates. Its aud must be the
  # expected audience on the app's Client authentication tab.
  def client_assertion
    File.read(ENV.fetch("CLIENT_ASSERTION_FILE")).strip
  end

  def code_challenge(code_verifier)
    Digest::SHA256.base64digest(code_verifier).tr("+/", "-_").delete("=")
  end

  def post_json(path, body)
    uri = URI("#{AUTH}#{path}")
    response = Net::HTTP.start(uri.host, uri.port, use_ssl: true, read_timeout: 10) do |http|
      http.post(uri.path, body.to_json, "content-type" => "application/json")
    end
    unless response.is_a?(Net::HTTPSuccess)
      raise "Request failed: #{response.code} #{response.body}"
    end

    JSON.parse(response.body)
  end
  ```
</CodeGroup>

## Step 1: Send your user to Claude to sign in

<Warning>
  If a desktop, mobile, CLI, or similar app waits for the sign-in’s result, [complete the sign-in on the device that runs it](https://platform.claude.com/docs/en/manage-claude/oauth-apps/sign-in-with-claude-flow#if-an-app-starts-the-sign-in). Otherwise, someone else can be signed in as your user.
</Warning>

When your user clicks your [Claude sign-in button](https://platform.claude.com/docs/en/manage-claude/oauth-apps/buttons#sign-in-with-claude), redirect their browser to the authorization endpoint, `https://auth.claude.com/oauth/authorize`. There, they sign in to Claude and approve your app.

First, your back end creates three new random values for this sign-in and stores them with the user’s browser session:

* `state`, which you check in Step 2.
* `nonce`, which you check in Step 4.
* A Proof Key for Code Exchange (PKCE) code verifier. You send the code challenge (the verifier’s base64url-encoded SHA-256 hash, known as the `S256` method) now and the verifier itself in Step 3. PKCE with `S256` is required.
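
If you don’t use a library for PKCE, the `S256` transform takes a few lines. This is a minimal sketch that follows RFC 7636 with only the standard library. The function names are hypothetical.

```python
import base64
import hashlib
import secrets


# Hypothetical helper: 64 random bytes encode to 86 URL-safe characters,
# inside the 43 to 128 that RFC 7636 allows.
def new_code_verifier() -> str:
    return secrets.token_urlsafe(64)


# Hypothetical helper: base64url(SHA-256(verifier)) with the padding removed.
def s256_challenge(code_verifier: str) -> str:
    digest = hashlib.sha256(code_verifier.encode("ascii")).digest()
    return base64.urlsafe_b64encode(digest).rstrip(b"=").decode("ascii")
```

The hash is one-way, so someone who sees the challenge in the URL can’t recover the verifier that Step 3 needs.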

The cookie that ties these values to the browser must arrive on the redirect from `auth.claude.com`. Browsers don’t send `Strict` cookies on a navigation from another site, so this cookie needs `SameSite=Lax`. It can be a separate cookie, so your main session cookie can stay `Strict`.
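
One way to set a separate cookie is to keep the values on the server and give the browser only a random key. This is a minimal sketch. The cookie name, the 10-minute lifetime, the function name, and the in-memory store are assumptions. A real back end would likely use a shared store with expiry.

```python
import secrets
from http.cookies import SimpleCookie

COOKIE_NAME = "claude_sign_in"  # hypothetical name
pending_sign_ins: dict = {}  # hypothetical store, keyed by cookie value


# Hypothetical helper: store the values and return a Set-Cookie header value.
def remember_sign_in(values: dict) -> str:
    key = secrets.token_urlsafe(32)
    pending_sign_ins[key] = values  # state, nonce, and code verifier

    cookie = SimpleCookie()
    cookie[COOKIE_NAME] = key
    morsel = cookie[COOKIE_NAME]
    morsel["samesite"] = "Lax"  # sent on the redirect back from auth.claude.com
    morsel["secure"] = True  # HTTPS only
    morsel["httponly"] = True  # hidden from page scripts
    morsel["path"] = "/claude/callback"  # the path of the redirect URI
    morsel["max-age"] = 600  # assumption: 10 minutes to finish signing in
    return morsel.OutputString()
```

Send the returned value in a `Set-Cookie` header on the same response that redirects the browser.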

The examples ask for the scopes `openid email`: the user’s identity and email address. The approval page lists **Confirm your identity** and **Share your email address**. To get the user’s name as well, add `profile`. For these scopes, the approval page [doesn’t ask for an organization](https://platform.claude.com/docs/en/manage-claude/oauth-apps/sign-in-with-claude-scopes-tokens-and-claims#scopes).

Put your client ID, redirect URI, scopes, `state`, `nonce`, and code challenge in the authorization URL’s query string, with `response_type=code` and `code_challenge_method=S256`. The code verifier stays out of it:

<CodeGroup exclude="shell:cURL, shell:CLI">
  <CodeGroupItem language="cURL">
    Build this URL with your application’s code.
  </CodeGroupItem>

  <CodeGroupItem language="CLI">
    Build this URL with your application’s code.
  </CodeGroupItem>

  ```python Python
  def authorization_request() -> dict:
      state = secrets.token_urlsafe(32)
      nonce = secrets.token_urlsafe(32)
      code_verifier = secrets.token_urlsafe(64)
      code_challenge = create_s256_code_challenge(code_verifier)

      query = urlencode(
          {
              "response_type": "code",
              "client_id": CLIENT_ID,
              "redirect_uri": REDIRECT_URI,
              "scope": "openid email",
              "state": state,
              "nonce": nonce,
              "code_challenge": code_challenge,
              "code_challenge_method": "S256",
          }
      )

      return {
          "state": state,
          "nonce": nonce,
          "code_verifier": code_verifier,
          "authorize_url": f"{AUTH}/oauth/authorize?{query}",
      }


  request = authorization_request()  # on each click, store it in the user's session
  redirect_to = request["authorize_url"]  # answer the click with a 302 to this URL
  ```

  ```typescript TypeScript
  // Call this on each click, and store the result in the user's session.
  function authorizationRequest() {
    const state = randomBytes(32).toString("base64url");
    const nonce = randomBytes(32).toString("base64url");
    const codeVerifier = randomBytes(64).toString("base64url");

    const query = new URLSearchParams({
      response_type: "code",
      client_id: CLIENT_ID,
      redirect_uri: REDIRECT_URI,
      scope: "openid email",
      state,
      nonce,
      code_challenge: createHash("sha256").update(codeVerifier).digest("base64url"),
      code_challenge_method: "S256"
    });

    // Answer the click with a 302 to authorizeUrl
    return { state, nonce, codeVerifier, authorizeUrl: `${AUTH}/oauth/authorize?${query}` };
  }
  ```

  ```csharp C#
  // Call this on each click, and store the result in the user's session.
  Dictionary<string, string> AuthorizationRequest()
  {
      var state = RandomValue(32);
      var nonce = RandomValue(32);
      var codeVerifier = RandomValue(64);

      var authorizeUrl = AuthorizeEndpoint(
          new()
          {
              ["response_type"] = "code",
              ["client_id"] = ClientId,
              ["redirect_uri"] = RedirectUri,
              ["scope"] = "openid email",
              ["state"] = state,
              ["nonce"] = nonce,
              ["code_challenge"] = CodeChallenge(codeVerifier),
              ["code_challenge_method"] = "S256",
          }
      );

      return new()
      {
          ["state"] = state,
          ["nonce"] = nonce,
          ["code_verifier"] = codeVerifier,
          ["authorize_url"] = authorizeUrl, // answer the click with a 302 to this URL
      };
  }
  ```

  ```go Go
  // Call this on each click, and store the result in the user's session.
  func authorizationRequest() signIn {
  	state := rand.Text()
  	nonce := rand.Text()
  	codeVerifier := rand.Text() + rand.Text() // PKCE needs at least 43 characters

  	query := url.Values{
  		"response_type":         {"code"},
  		"client_id":             {clientID},
  		"redirect_uri":          {redirectURI},
  		"scope":                 {"openid email"},
  		"state":                 {state},
  		"nonce":                 {nonce},
  		"code_challenge":        {codeChallenge(codeVerifier)},
  		"code_challenge_method": {"S256"},
  	}

  	return signIn{
  		State:        state,
  		Nonce:        nonce,
  		CodeVerifier: codeVerifier,
  		// Answer the click with a 302 to this URL
  		AuthorizeURL: auth + "/oauth/authorize?" + query.Encode(),
  	}
  }
  ```

  ```java Java
  // Call this on each click, and store the result in the user's session.
  Map<String, String> authorizationRequest() throws Exception {
      var state = randomValue(32);
      var nonce = randomValue(32);
      var codeVerifier = randomValue(64);

      var authorizeUrl = authorizeEndpoint(Map.of(
          "response_type", "code",
          "client_id", CLIENT_ID,
          "redirect_uri", REDIRECT_URI,
          "scope", "openid email",
          "state", state,
          "nonce", nonce,
          "code_challenge", codeChallenge(codeVerifier),
          "code_challenge_method", "S256"));

      return Map.of(
          "state", state,
          "nonce", nonce,
          "code_verifier", codeVerifier,
          "authorize_url", authorizeUrl); // answer the click with a 302 to this URL
  }
  ```

  ```php PHP
  /**
   * Call this on each click, and store the result in the user's session.
   *
   * @return array<string, string>
   */
  function authorizationRequest(): array
  {
      $state = base64Url(random_bytes(32));
      $nonce = base64Url(random_bytes(32));
      $codeVerifier = base64Url(random_bytes(64));

      $query = http_build_query([
          'response_type' => 'code',
          'client_id' => CLIENT_ID,
          'redirect_uri' => REDIRECT_URI,
          'scope' => 'openid email',
          'state' => $state,
          'nonce' => $nonce,
          'code_challenge' => base64Url(hash('sha256', $codeVerifier, binary: true)),
          'code_challenge_method' => 'S256',
      ]);

      return [
          'state' => $state,
          'nonce' => $nonce,
          'code_verifier' => $codeVerifier,
          // Answer the click with a 302 to this URL
          'authorize_url' => AUTH . "/oauth/authorize?{$query}",
      ];
  }
  ```

  ```ruby Ruby
  # Call this on each click, and store the result in the user's session.
  def authorization_request
    state = SecureRandom.urlsafe_base64(32)
    nonce = SecureRandom.urlsafe_base64(32)
    code_verifier = SecureRandom.urlsafe_base64(64)

    query = URI.encode_www_form(
      response_type: "code",
      client_id: CLIENT_ID,
      redirect_uri: REDIRECT_URI,
      scope: "openid email",
      state:,
      nonce:,
      code_challenge: code_challenge(code_verifier),
      code_challenge_method: "S256"
    )

    # Answer the click with a 302 to authorize_url
    {
      "state" => state,
      "nonce" => nonce,
      "code_verifier" => code_verifier,
      "authorize_url" => "#{AUTH}/oauth/authorize?#{query}"
    }
  end
  ```
</CodeGroup>

Three more cases change this step:

* **You want the URL’s values out of the browser:** [Send a pushed authorization request](https://platform.claude.com/docs/en/manage-claude/oauth-apps/sign-in-with-claude-flow#pushed-authorization-request). It adds a request from your back end.
* **You need a new ID token later:** [Ask for a refresh token](https://platform.claude.com/docs/en/manage-claude/oauth-apps/sign-in-with-claude-flow#refresh-token).
* **The user is already logged in to your product and is adding Claude as a login:** [Start from a form](https://platform.claude.com/docs/en/manage-claude/oauth-apps/sign-in-with-claude-flow#add-claude-to-an-account), not a link.

## Step 2: Check the callback

After your user approves, `auth.claude.com` redirects their browser to your redirect URI with a one-time code:

```text wrap
https://app.example.com/claude/callback?code=AUTH_CODE&iss=https%3A%2F%2Fidentity.anthropic.com%2Fusers&state=RANDOM_STATE
```

If your user declines, the redirect carries an error instead of a code:

```text wrap
https://app.example.com/claude/callback?error=access_denied&error_description=the+user+declined+the+request&iss=https%3A%2F%2Fidentity.anthropic.com%2Fusers&state=RANDOM_STATE
```
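
Both callbacks carry URL-encoded values, so decode them before you compare. Most web frameworks do this for you. This is a minimal sketch of the same step with a hypothetical function name. It also rejects repeated parameters, which OAuth 2.0 (RFC 6749) doesn’t allow in a response.

```python
from urllib.parse import parse_qsl, urlsplit


# Hypothetical helper: decode the callback's query string into a dict.
def callback_params(url: str) -> dict:
    pairs = parse_qsl(urlsplit(url).query, keep_blank_values=True)
    params = dict(pairs)
    if len(params) != len(pairs):  # dict() merged a repeated name
        raise ValueError("repeated parameter in callback")
    return params


params = callback_params(
    "https://app.example.com/claude/callback?code=AUTH_CODE"
    "&iss=https%3A%2F%2Fidentity.anthropic.com%2Fusers&state=RANDOM_STATE"
)
print(params["iss"])  # https://identity.anthropic.com/users
```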

Check every callback to confirm that it answers your request. If `state` or `iss` is missing or doesn’t match, stop and redirect to an error page so that the code isn’t left in the address bar. Make these checks in order:

1. **Check `state`.** It must match the value you stored in Step 1. Read that value from this browser’s own session. If you look it up by the callback’s `state` instead, the check passes in any browser, so a forwarded link can sign your user in as someone else.
2. **Check `iss`.** It names the sign-in’s issuer. After URL decoding, it must be exactly `https://identity.anthropic.com/users`, even though the redirect comes from `auth.claude.com`.
3. **Check for `error`.** If it’s present, stop and tell your user that the sign-in didn’t complete. Don’t assume that they declined, because you also get `access_denied` when they [can’t approve the request](https://platform.claude.com/docs/en/manage-claude/oauth-apps/sign-in-with-claude-scopes-tokens-and-claims#errors).

If the checks pass and the callback has a `code`, continue to Step 3 right away: the code is single-use and expires after 5 minutes.
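
The checks above can be sketched together with the session lookup, which is the part that stops a forwarded link. This minimal sketch assumes that Step 1 set a cookie whose value is a key into a server-side store. The cookie name, the `pending` store, and the function name are hypothetical.

```python
import secrets
from http.cookies import SimpleCookie

ISSUER = "https://identity.anthropic.com/users"
COOKIE_NAME = "claude_sign_in"  # hypothetical name


# Hypothetical helper: return the stored values and the code, or raise.
def check_callback(cookie_header: str, params: dict, pending: dict) -> tuple:
    # Find the stored values by this browser's cookie, never by params["state"].
    # pop() removes them, so they can't be used for a second callback.
    morsel = SimpleCookie(cookie_header).get(COOKIE_NAME)
    stored = pending.pop(morsel.value, None) if morsel is not None else None
    if not stored or not stored.get("state"):
        raise ValueError("no sign-in in progress for this browser")

    received = params.get("state", "").encode()
    if not secrets.compare_digest(received, stored["state"].encode()):
        raise ValueError("state does not match")
    if params.get("iss") != ISSUER:
        raise ValueError("iss does not match")
    if "error" in params:  # for example access_denied
        raise PermissionError(params["error"])
    if not params.get("code"):
        raise ValueError("code is missing")
    return stored, params["code"]
```

Because the values are removed before the checks run, any failed callback ends that attempt and your user starts again from the button.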

## Step 3: Exchange the code for an ID token

Send the code, the code verifier, and your client assertion to the token endpoint, `https://auth.claude.com/v1/oauth/token`. The ID token never passes through the browser.

An authentication library might skip security checks if you replace its token request with this one. Before you do, see [If you use an authentication library](https://platform.claude.com/docs/en/manage-claude/oauth-apps/sign-in-with-claude-flow#authentication-library).

This example uses the callback’s query parameters and the values you stored in Step 1:

<CodeGroup exclude="shell:CLI">
  ```bash cURL
  # Send this only after you check the callback's state, iss, and error
  curl https://auth.claude.com/v1/oauth/token \
    -H "content-type: application/json" \
    -d @- <<'JSON'
  {
    "grant_type": "authorization_code",
    "code": "AUTH_CODE",
    "code_verifier": "ORIGINAL_CODE_VERIFIER",
    "redirect_uri": "https://app.example.com/claude/callback",
    "client_id": "clid_01ABcDeFgHiJkLmNoPqRsTuV",
    "client_assertion_type": "urn:ietf:params:oauth:client-assertion-type:jwt-bearer",
    "client_assertion": "YOUR_CLIENT_ASSERTION_JWT"
  }
  JSON
  ```

  <CodeGroupItem language="CLI">
    The `ant` CLI has no command for `auth.claude.com`. Send the request with cURL or in your application’s language.
  </CodeGroupItem>

  ```python Python
  def handle_callback(stored: dict, params: dict) -> str:
      if not secrets.compare_digest(
          params.get("state", "").encode(), stored["state"].encode()
      ):
          raise ValueError("state does not match")  # redirect to your error page
      if params.get("iss") != "https://identity.anthropic.com/users":
          raise ValueError("iss does not match")  # redirect to your error page
      if "error" in params:  # for example access_denied
          raise PermissionError(params["error"])
      code = params["code"]  # single-use, expires after 5 minutes
      response = httpx.post(
          f"{AUTH}/v1/oauth/token",
          json={
              "grant_type": "authorization_code",
              "code": code,
              "code_verifier": stored["code_verifier"],
              "redirect_uri": REDIRECT_URI,
              "client_id": CLIENT_ID,
              "client_assertion_type": JWT_BEARER,
              "client_assertion": client_assertion(),
          },
          timeout=10,  # seconds; httpx doesn't follow redirects by default
      )
      response.raise_for_status()
      # Validate the ID token before you use its claims
      return response.json()["id_token"]
  ```

  ```typescript TypeScript
  async function handleCallback(
    stored: { state: string; codeVerifier: string },
    params: URLSearchParams
  ) {
    const received = new TextEncoder().encode(params.get("state") ?? "");
    const expected = new TextEncoder().encode(stored.state);
    if (
      !stored.state ||
      received.length !== expected.length ||
      !timingSafeEqual(received, expected)
    ) {
      throw new Error("state does not match"); // redirect to your error page
    }
    if (params.get("iss") !== "https://identity.anthropic.com/users") {
      throw new Error("iss does not match"); // redirect to your error page
    }
    if (params.has("error")) {
      throw new Error(`Sign-in failed: ${params.get("error")}`); // for example access_denied
    }
    const code = params.get("code"); // single-use, expires after 5 minutes
    if (!code) {
      throw new Error("code is missing");
    }

    const response = await postJson("/v1/oauth/token", {
      grant_type: "authorization_code",
      code,
      code_verifier: stored.codeVerifier,
      redirect_uri: REDIRECT_URI,
      client_id: CLIENT_ID,
      client_assertion_type: JWT_BEARER,
      client_assertion: await clientAssertion()
    });
    // Validate the ID token before you use its claims
    return response.id_token as string;
  }
  ```

  ```csharp C#
  async Task<string> HandleCallback(
      Dictionary<string, string> stored,
      Dictionary<string, string> parameters
  )
  {
      var received = Encoding.UTF8.GetBytes(parameters.GetValueOrDefault("state", ""));
      if (!CryptographicOperations.FixedTimeEquals(received, Encoding.UTF8.GetBytes(stored["state"])))
      {
          // Redirect to your error page
          throw new InvalidOperationException("state does not match");
      }
      if (parameters.GetValueOrDefault("iss") != "https://identity.anthropic.com/users")
      {
          // Redirect to your error page
          throw new InvalidOperationException("iss does not match");
      }
      if (parameters.TryGetValue("error", out var error)) // for example access_denied
      {
          throw new InvalidOperationException($"Sign-in failed: {error}");
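      }
      if (string.IsNullOrEmpty(parameters.GetValueOrDefault("code")))
      {
          throw new InvalidOperationException("code is missing");
      }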

      var response = await PostJson(
          "/v1/oauth/token",
          new()
          {
              ["grant_type"] = "authorization_code",
              ["code"] = parameters["code"], // single-use, expires after 5 minutes
              ["code_verifier"] = stored["code_verifier"],
              ["redirect_uri"] = RedirectUri,
              ["client_id"] = ClientId,
              ["client_assertion_type"] = JwtBearer,
              ["client_assertion"] = await ClientAssertion(),
          }
      );
      // Validate the ID token before you use its claims
      return response.GetProperty("id_token").GetString()!;
  }
  ```

  ```go Go
  func handleCallback(stored signIn, params url.Values) (string, error) {
  	received := []byte(params.Get("state"))
  	if stored.State == "" || subtle.ConstantTimeCompare(received, []byte(stored.State)) != 1 {
  		return "", errors.New("state does not match") // redirect to your error page
  	}
  	if params.Get("iss") != "https://identity.anthropic.com/users" {
  		return "", errors.New("iss does not match") // redirect to your error page
  	}
  	if params.Has("error") { // for example access_denied
  		return "", fmt.Errorf("sign-in failed: %s", params.Get("error"))
  	}
  	code := params.Get("code") // single-use, expires after 5 minutes
  	if code == "" {
  		return "", errors.New("code is missing")
  	}
  	assertion, err := clientAssertion()
  	if err != nil {
  		return "", err
  	}

  	var result struct {
  		IDToken string `json:"id_token"`
  	}
  	err = postJSON("/v1/oauth/token", map[string]string{
  		"grant_type":            "authorization_code",
  		"code":                  code,
  		"code_verifier":         stored.CodeVerifier,
  		"redirect_uri":          redirectURI,
  		"client_id":             clientID,
  		"client_assertion_type": jwtBearer,
  		"client_assertion":      assertion,
  	}, &result)
  	// Validate the ID token before you use its claims
  	return result.IDToken, err
  }
  ```

  ```java Java
  String handleCallback(Map<String, String> stored, Map<String, String> params) throws Exception {
      var received = params.getOrDefault("state", "").getBytes(StandardCharsets.UTF_8);
      if (!MessageDigest.isEqual(received, stored.get("state").getBytes(StandardCharsets.UTF_8))) {
          throw new IllegalStateException("state does not match"); // redirect to your error page
      }
      if (!"https://identity.anthropic.com/users".equals(params.get("iss"))) {
          throw new IllegalStateException("iss does not match"); // redirect to your error page
      }
      if (params.containsKey("error")) { // for example access_denied
          throw new IllegalStateException("Sign-in failed: " + params.get("error"));
      }

      var response = postJson("/v1/oauth/token", Map.of(
          "grant_type", "authorization_code",
          "code", params.get("code"), // single-use, expires after 5 minutes
          "code_verifier", stored.get("code_verifier"),
          "redirect_uri", REDIRECT_URI,
          "client_id", CLIENT_ID,
          "client_assertion_type", JWT_BEARER,
          "client_assertion", clientAssertion()));
      // Validate the ID token before you use its claims
      return response.get("id_token").asText();
  }
  ```

  ```php PHP
  /**
   * @param array<string, string> $stored
   * @param array<string, mixed> $params
   */
  function handleCallback(array $stored, array $params): string
  {
      $state = $params['state'] ?? null;
      if (!is_string($state) || !hash_equals($stored['state'], $state)) {
          throw new \RuntimeException('state does not match'); // redirect to your error page
      }
      if (($params['iss'] ?? null) !== 'https://identity.anthropic.com/users') {
          throw new \RuntimeException('iss does not match'); // redirect to your error page
      }
      if (isset($params['error'])) { // for example access_denied
          throw new \RuntimeException('Sign-in failed: ' . json_encode($params['error']));
      }
      $code = $params['code'] ?? null; // single-use, expires after 5 minutes
      if (!is_string($code)) {
          throw new \RuntimeException('code is missing');
      }

      /** @var array{id_token: string} $response */
      $response = postJson('/v1/oauth/token', [
          'grant_type' => 'authorization_code',
          'code' => $code,
          'code_verifier' => $stored['code_verifier'],
          'redirect_uri' => REDIRECT_URI,
          'client_id' => CLIENT_ID,
          'client_assertion_type' => JWT_BEARER,
          'client_assertion' => clientAssertion(),
      ]);

      // Validate the ID token before you use its claims
      return $response['id_token'];
  }
  ```

  ```ruby Ruby
  def handle_callback(stored, params)
    unless OpenSSL.secure_compare(params["state"].to_s, stored.fetch("state"))
      raise "state does not match" # redirect to your error page
    end
    unless params["iss"] == "https://identity.anthropic.com/users"
      raise "iss does not match" # redirect to your error page
    end
    raise "Sign-in failed: #{params["error"]}" if params.key?("error") # for example access_denied

    response = post_json("/v1/oauth/token", {
      grant_type: "authorization_code",
      code: params.fetch("code"), # single-use, expires after 5 minutes
      code_verifier: stored.fetch("code_verifier"),
      redirect_uri: REDIRECT_URI,
      client_id: CLIENT_ID,
      client_assertion_type: JWT_BEARER,
      client_assertion:
    })
    # Validate the ID token before you use its claims
    response.fetch("id_token")
  end
  ```
</CodeGroup>

The response contains the ID token in `id_token`. Sign-in doesn’t need `access_token`:

```json
{
  "access_token": "EXAMPLE_ACCESS_TOKEN",
  "token_type": "Bearer",
  "expires_in": 3600,
  "id_token": "EXAMPLE_ID_TOKEN",
  "scope": "openid email"
}
```

## Step 4: Validate the ID token

The ID token is a JWT: a set of facts about your user, called claims, that Anthropic signs. The Step 3 examples return it without validating it. Use a JWT library to verify the signature, and give the library two things:

* **The keys:** Anthropic’s public keys are at the `jwks_uri` in the [discovery document](https://platform.claude.com/docs/en/manage-claude/oauth-apps/sign-in-with-claude-scopes-tokens-and-claims#discovery-document-values).
* **The signing algorithm:** Allow only the one that your app uses, not every algorithm in the discovery document. That’s ES256 unless you switched your app to RS256.

Then, reject the ID token unless all of the following are true:

* `iss` is `https://identity.anthropic.com/users`.
* `aud` is your client ID.
* `exp` is in the future.
* `nonce` matches the value you stored in Step 1.

Most JWT libraries check the signature and `exp`. Many check `iss` and `aud` only when you pass the expected values, so pass them. Compare `nonce` yourself. For the full list of claims, see [ID token claims](https://platform.claude.com/docs/en/manage-claude/oauth-apps/sign-in-with-claude-scopes-tokens-and-claims#id-token-claims).
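
The four claim checks could look like this minimal sketch. It assumes that your JWT library has already verified the signature and decoded the token into a `claims` dictionary. The name `check_claims` is hypothetical.

```python
import hmac
import time

ISSUER = "https://identity.anthropic.com/users"


def check_claims(claims: dict, client_id: str, stored_nonce: str) -> dict:
    """Hypothetical helper. Call it only after the signature is verified."""
    if claims.get("iss") != ISSUER:
        raise ValueError("iss does not match")

    if claims.get("aud") != client_id:
        raise ValueError("aud does not match")

    exp = claims.get("exp")  # seconds since the Unix epoch
    if not isinstance(exp, (int, float)) or exp <= time.time():
        raise ValueError("exp is missing or in the past")

    # Reject an empty stored nonce so that it can't match an empty claim
    nonce = claims.get("nonce")
    if (
        not stored_nonce
        or not isinstance(nonce, str)
        or not hmac.compare_digest(nonce.encode(), stored_nonce.encode())
    ):
        raise ValueError("nonce does not match")

    return claims
```

These checks don’t replace signature verification. Without it, anyone could write a token that passes all four.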

If your library rejects the algorithm or you don’t use a library, see [Verify ID token signatures](https://platform.claude.com/docs/en/manage-claude/oauth-apps/sign-in-with-claude-id-token-signatures).

## Step 5: Create or link your user’s account

Look up your user’s account by the ID token’s `sub` claim, not the email address. `sub` stays the same each time a person signs in to the same OAuth app. Each app receives a different `sub` for the same person, including your own test and production apps.

If an account has that `sub`, start your own session for your user.

If the `sub` is new, check whether an account already has the [same email address](https://platform.claude.com/docs/en/manage-claude/oauth-apps/sign-in-with-claude-flow#compare-email-addresses) so that your user doesn’t get a second account. This check needs the `email` scope. Then, check the ID token’s [`email_verified` claim](https://platform.claude.com/docs/en/manage-claude/oauth-apps/sign-in-with-claude-scopes-tokens-and-claims#email-verified), which is either `true` or absent:

* **No account has the address:** [Present your privacy policy and your own terms](https://platform.claude.com/docs/en/manage-claude/oauth-apps/sign-in-with-claude-flow#sign-in-data). Then, create an account.
* **An account has the address, and `email_verified` is `true`:** Use that account. Your user doesn’t need to log in to it.
* **An account has the address, and `email_verified` is absent:** Require your user to log in to that account once to prove that it’s theirs, even if the browser is already logged in to it. If they log in to another account, don’t link it.

<Warning>
  Don’t store the `sub` on an account only because the browser is logged in to it. First, see [If a logged-in user adds Claude to their account](https://platform.claude.com/docs/en/manage-claude/oauth-apps/sign-in-with-claude-flow#add-claude-to-an-account).
</Warning>

Store the `sub` on the new or existing account. Then, start your own session for your user.
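
One way to sketch this step is a function that picks the next action from validated claims. The `Account` type, the two lookup functions, and the action names are hypothetical. The sketch assumes that you requested the `email` scope and that `find_by_email` compares addresses exactly, apart from the case of A to Z.

```python
from dataclasses import dataclass
from typing import Callable, Optional


@dataclass
class Account:  # hypothetical: stands in for your account record
    id: str
    email: str


Lookup = Callable[[str], Optional[Account]]


def next_action(
    claims: dict, find_by_sub: Lookup, find_by_email: Lookup
) -> tuple[str, Optional[Account]]:
    """Hypothetical helper. Returns an action name and the account it applies to."""
    account = find_by_sub(claims["sub"])
    if account is not None:
        return "start_session", account

    # The sub is new. Assumption: the email scope was granted.
    account = find_by_email(claims["email"])
    if account is None:
        return "show_terms_then_create", None

    # email_verified is either true or absent, so accept only True
    if claims.get("email_verified") is True:
        return "link_then_start_session", account
    return "require_login_then_link", account
```

For `require_login_then_link`, store the `sub` only if the account that your user logs in to is the one this function returned.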

### Compare email addresses

Look up accounts by the ID token’s `email` claim, ignoring case. Your database might also return addresses that aren’t the same, such as when its collation ignores accents. Linking to one of those could let your user into another person’s account. Compare each returned address with the claim in your code:

1. Lowercase only the letters A to Z in both addresses. Don’t use a built-in case function, which might also change other letters.
2. Check that the whole addresses are identical. Don’t remove dots or anything after a `+`.

If the addresses differ, that account doesn’t have your user’s address. Leave it unchanged.
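
A minimal sketch of this comparison follows, with a hypothetical `same_address` helper. It shows why a built-in case function is risky: Python’s `str.lower()` turns the Kelvin sign (U+212A) into a plain `k`.

```python
import string

# Maps only A to Z to a to z and leaves every other character unchanged
ASCII_LOWER = str.maketrans(string.ascii_uppercase, string.ascii_lowercase)


def same_address(claimed: str, stored: str) -> bool:
    """Hypothetical helper. Compares whole addresses, keeping dots and + suffixes."""
    return claimed.translate(ASCII_LOWER) == stored.translate(ASCII_LOWER)


print(same_address("Kate@Example.com", "kate@example.com"))  # True
print(same_address("kate+work@example.com", "kate@example.com"))  # False
print(same_address("\u212aate@example.com", "kate@example.com"))  # False
print("\u212aate@example.com".lower() == "kate@example.com")  # True, a wrong match
```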

Don’t upsert on the address or let an authentication library link accounts by email address unless it follows every rule in this step.

## Plan for lost access to Claude

Give every account another way to log in. Some people in Claude Enterprise organizations [can’t sign in with Claude](https://platform.claude.com/docs/en/manage-claude/oauth-apps/sign-in-with-claude-scopes-tokens-and-claims#errors), even if they signed up that way earlier.

Anthropic doesn’t notify your app when your user deletes their Claude account. After that, they can no longer sign in with Claude. You decide what to do with their account in your product.

## Follow the terms for Sign-In Data

Under Section 2 of the [Linked Identity Terms](https://www.anthropic.com/legal/linked-identity-terms), you must maintain a privacy policy that covers Sign-In Data, such as name and email address. Present that policy and your own terms to your user before creating an account for them. You must delete Sign-In Data within 30 days after their account with you closes or at their request, unless law requires you to keep it.

## Special cases

### If an app waits for the sign-in’s result

Don’t receive the callback on your back end and send the result to the waiting app, such as by polling. A matching `state` doesn’t show who approved. An attacker can start a sign-in, send its link to another person, and be signed in as that person once they approve.

Instead, complete the sign-in on the device that started it:

1. Do Step 1 in the app. Create and store `state`, `nonce`, and the code verifier there, and open the authorization URL in a browser. For a confidential client, put the request parameters in the URL, with the code challenge and never the code verifier, because the app doesn’t hold the client assertion that a [pushed authorization request](https://platform.claude.com/docs/en/manage-claude/oauth-apps/sign-in-with-claude-flow#pushed-authorization-request) needs.
2. Receive the callback in the app, and check `state` and `iss` there.
3. Do Steps 3 to 5 in the app or on your back end, depending on your client type.

The kind of app determines the redirect URI:

* **Desktop or CLI app:** It can use a [local redirect URI](https://platform.claude.com/docs/en/manage-claude/oauth-apps/sign-in-with-claude-scopes-tokens-and-claims#local-redirect-uris).
* **Mobile app:** It can use its own HTTPS redirect URI that opens the app. If that URI opens in a browser instead, have the server at that URI discard the code and redirect to an error page.
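
For a desktop or CLI app, receiving the callback on the device might look like this sketch. The function names are hypothetical. It uses the host, port, and path of your app’s redirect URI, and it redirects to your error page if a check fails.

```python
import hmac
import webbrowser
from http.server import BaseHTTPRequestHandler, HTTPServer
from urllib.parse import parse_qs, urlsplit

ISSUER = "https://identity.anthropic.com/users"


def read_callback(path: str, stored_state: str) -> str:
    """Hypothetical helper. Checks state and iss, and then returns the code."""
    params = {k: v[0] for k, v in parse_qs(urlsplit(path).query).items()}
    received = params.get("state", "").encode()
    if not stored_state or not hmac.compare_digest(received, stored_state.encode()):
        raise ValueError("state does not match")
    if params.get("iss") != ISSUER:
        raise ValueError("iss does not match")
    if "error" in params:
        raise ValueError(f"Sign-in failed: {params['error']}")
    if "code" not in params:
        raise ValueError("code is missing")
    return params["code"]


def wait_for_code(
    authorization_url: str, redirect_uri: str, error_url: str, stored_state: str
) -> str:
    """Hypothetical helper. Opens the browser and waits for one callback."""
    redirect = urlsplit(redirect_uri)
    received: list[str | ValueError] = []

    class Handler(BaseHTTPRequestHandler):
        def do_GET(self):
            if urlsplit(self.path).path != redirect.path:
                self.send_error(404)
                return
            try:
                received.append(read_callback(self.path, stored_state))
            except ValueError as error:
                received.append(error)
                # Redirect so that the code isn't left in the address bar
                self.send_response(302)
                self.send_header("Location", error_url)
                self.end_headers()
                return
            self.send_response(200)
            self.send_header("Content-Type", "text/plain; charset=utf-8")
            self.end_headers()
            self.wfile.write(b"You can close this tab.")

        def log_message(self, format, *args):
            pass  # keep the code out of the terminal output

    # Start listening before the browser can redirect back.
    with HTTPServer((redirect.hostname, redirect.port), Handler) as server:
        webbrowser.open(authorization_url)
        while not received:
            server.handle_request()
    if isinstance(received[0], ValueError):
        raise received[0]
    return received[0]
```

The loop ignores requests for other paths, such as a favicon. A real app would likely also stop waiting after a timeout.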

The client type determines where Steps 3 to 5 run:

* **Public client:** Do them in the app.
* **Confidential client:** Send the code, code verifier, `nonce`, and redirect URI to your back end for those steps. Return your session in the response body, not as a cookie.
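
For a confidential client, the back-end endpoint could follow this framework-neutral sketch. The JSON field names, the `session` response field, and the three functions passed in for Steps 3 to 5 are hypothetical.

```python
import json
from typing import Callable

REQUIRED = ("code", "code_verifier", "nonce", "redirect_uri")  # assumed field names
HEADERS = {"Content-Type": "application/json", "Cache-Control": "no-store"}


def complete_app_sign_in(
    raw_body: bytes,
    exchange_code: Callable[[str, str, str], str],  # Step 3, returns the ID token
    validate_id_token: Callable[[str, str], dict],  # Step 4, returns the claims
    start_session: Callable[[dict], str],  # Step 5, returns your session token
) -> tuple[int, dict, bytes]:
    """Hypothetical handler. Returns the status, headers, and response body."""
    try:
        body = json.loads(raw_body)
    except ValueError:
        body = None
    if not isinstance(body, dict) or not all(
        isinstance(body.get(name), str) and body[name] for name in REQUIRED
    ):
        return 400, HEADERS, json.dumps({"error": "invalid request"}).encode()

    id_token = exchange_code(body["code"], body["code_verifier"], body["redirect_uri"])
    claims = validate_id_token(id_token, body["nonce"])

    # The session goes in the body, with no Set-Cookie header
    return 200, HEADERS, json.dumps({"session": start_session(claims)}).encode()
```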

If the app opens your own login page instead, that page must act as the app’s OAuth server, as [RFC 8252](https://www.rfc-editor.org/rfc/rfc8252) describes:

1. The app sends its own `state` and code challenge.
2. Your page passes the app only a single-use code, and only by redirecting to a registered URI that the app receives on the device. Match that URI exactly, except for a local URI’s port. If an HTTPS URI opens in a browser instead, have its server discard the code and redirect to an error page.
3. The app checks `state` on return and redeems the code with its verifier.
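
Your server’s side of items 2 and 3 can be sketched as follows. All names are hypothetical. The in-memory store, the 60-second lifetime, the S256 challenge method, and treating only `127.0.0.1` and `[::1]` as local are assumptions.

```python
import base64
import hashlib
import hmac
import re
import secrets
import time

# Assumption: these two loopback addresses are the only local hosts
LOCAL_PORT = re.compile(r"\A(http://(?:127\.0\.0\.1|\[::1\])):[0-9]{1,5}(?=/|\Z)")
CODE_LIFETIME = 60  # seconds, an assumed value
codes: dict[str, tuple[str, str, float]] = {}  # stands in for shared storage


def redirect_uri_matches(requested: str, registered: str) -> bool:
    """Compares the strings exactly after dropping a local URI's port."""
    return LOCAL_PORT.sub(r"\1", requested) == LOCAL_PORT.sub(r"\1", registered)


def issue_code(account_id: str, code_challenge: str) -> str:
    """Creates a code that is bound to the app's code challenge."""
    code = secrets.token_urlsafe(32)
    codes[code] = (account_id, code_challenge, time.time() + CODE_LIFETIME)
    return code


def redeem_code(code: str, code_verifier: str) -> str:
    """Returns the account ID. Every attempt, even a failed one, uses up the code."""
    entry = codes.pop(code, None)
    if entry is None or entry[2] <= time.time():
        raise ValueError("code is unknown, used, or expired")

    account_id, code_challenge, _ = entry
    digest = hashlib.sha256(code_verifier.encode()).digest()
    expected = base64.urlsafe_b64encode(digest).rstrip(b"=")  # S256
    if not hmac.compare_digest(expected, code_challenge.encode()):
        raise ValueError("code verifier does not match")
    return account_id
```

Comparing the raw strings, rather than parsed URL parts, keeps the match exact because URL parsers can normalize or drop characters.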

These rules apply whether the app does Step 1 itself or opens your login page:

* Never let anyone paste the callback’s URL, or a code from the callback, into the app.
* If the callback can’t reach the device that started the sign-in, as with a chatbot, don’t start sign-ins there.
* Don’t start sign-ins on a page that identifies a chatbot’s or app’s user from something a person can forward. Examples are a token in the page’s URL and a code from the chatbot or app.
* For a CLI over SSH, have the user forward the local redirect URI’s port.

### If a logged-in user adds Claude to their account

Someone can trick your user’s browser into logging in to the wrong account, such as with an emailed sign-in link. If you then link Claude to that account, your user’s later sign-ins go there. To let a logged-in user add Claude as a way to log in, change the steps as follows:

1. Start Step 1 from a `POST` form, not a plain link. Cover the form with your cross-site request forgery (CSRF) protection. Use a token tied to the session.
2. Show the account’s verified email address on the form so that the user sees which account it is. Don’t let other sites show the form in a frame.
3. Put the account’s ID in the form. When the form arrives, continue only if that ID matches the account that’s logged in to this browser’s session. Store the session’s account ID on your server with `state`, `nonce`, and the code verifier.
4. Redirect from the form with status 302 or 303 because a 307 makes the browser resend the form’s contents to the new URL. If your Content Security Policy has a `form-action` directive, add `https://auth.claude.com` to it.
5. Before Step 3, check that the stored account is still the one logged in to this browser’s session. If it isn’t, or if no one is logged in, redirect to an error page and don’t exchange the code.
6. In Step 5, skip the email lookup and store the `sub` on that account. If another account already has that `sub`, show an error instead.
7. After you link the account or show an error, delete the values that you stored in item 3 so that nobody can reuse them.
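
The account checks in these steps might look like this sketch. It assumes a server-side `session` dictionary, and the field and function names are hypothetical. `validate_callback` stands in for Steps 2 to 4, and `owners` stands in for a table that maps each `sub` to an account ID.

```python
import hmac
import secrets
from typing import Callable

# One possible header for the form page: no framing, and allow the redirect
FORM_HEADERS = {
    "Content-Security-Policy": (
        "frame-ancestors 'none'; form-action 'self' https://auth.claude.com"
    )
}


def start_link(session: dict, form: dict) -> dict:
    """Hypothetical POST handler logic. Redirect with a 302 or 303 afterward."""
    token = session.get("csrf_token", "")
    sent = form.get("csrf_token", "")
    if not token or not hmac.compare_digest(sent.encode(), token.encode()):
        raise PermissionError("CSRF token does not match")

    account_id = session.get("account_id")
    if not account_id or form.get("account_id") != account_id:
        raise PermissionError("the form is for a different account")

    session["pending_link"] = {
        "account_id": account_id,
        "state": secrets.token_urlsafe(32),
        "nonce": secrets.token_urlsafe(32),
        "code_verifier": secrets.token_urlsafe(64),
    }
    return session["pending_link"]


def finish_link(
    session: dict, validate_callback: Callable[[dict], dict], owners: dict[str, str]
) -> None:
    """Hypothetical callback logic. Links the sub to the stored account."""
    # Removing the values first deletes them on success and on every error
    pending = session.pop("pending_link", None)
    if pending is None or pending["account_id"] != session.get("account_id"):
        raise PermissionError("the logged-in account changed")  # code not exchanged

    claims = validate_callback(pending)  # Steps 2 to 4

    # Keeps an existing owner, or stores this account if the sub is new
    owner = owners.setdefault(claims["sub"], pending["account_id"])
    if owner != pending["account_id"]:
        raise PermissionError("another account already has this sub")
```

In a database, a unique constraint on the `sub` column can enforce the last check when two requests arrive at once.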

### If you use an authentication library

If you replace the library’s token request with your own, the library might skip the checks in Steps 2 and 4, including the signature check. NextAuth.js v4 skips them. In that case, make the checks yourself. Before you let a library link accounts, see [Compare email addresses](https://platform.claude.com/docs/en/manage-claude/oauth-apps/sign-in-with-claude-flow#compare-email-addresses).

### If you want to keep the values out of the browser

With a pushed authorization request (PAR), your back end sends the Step 1 request values to `auth.claude.com` with its client assertion and receives a short-lived `request_uri`. The browser then carries only your client ID and the `request_uri`. A [public client](https://platform.claude.com/docs/en/manage-claude/oauth-apps/sign-in-with-claude-scopes-tokens-and-claims#public-clients) leaves out the client assertion.

<CodeGroup exclude="shell:CLI">
  ```bash cURL
  curl https://auth.claude.com/v1/oauth/par \
    -H "content-type: application/json" \
    -d @- <<'JSON'
  {
    "response_type": "code",
    "client_id": "clid_01ABcDeFgHiJkLmNoPqRsTuV",
    "redirect_uri": "https://app.example.com/claude/callback",
    "scope": "openid email",
    "state": "RANDOM_STATE",
    "nonce": "RANDOM_NONCE",
    "code_challenge": "BASE64URL_SHA256_OF_VERIFIER",
    "code_challenge_method": "S256",
    "client_assertion_type": "urn:ietf:params:oauth:client-assertion-type:jwt-bearer",
    "client_assertion": "YOUR_CLIENT_ASSERTION_JWT"
  }
  JSON
  ```

  <CodeGroupItem language="CLI">
    The `ant` CLI has no command for `auth.claude.com`. Send the request with cURL or in your application’s language.
  </CodeGroupItem>

  ```python Python
  def push_authorization_request() -> dict:
      state = secrets.token_urlsafe(32)
      nonce = secrets.token_urlsafe(32)
      code_verifier = secrets.token_urlsafe(64)
      code_challenge = create_s256_code_challenge(code_verifier)

      response = httpx.post(
          f"{AUTH}/v1/oauth/par",
          json={
              "response_type": "code",
              "client_id": CLIENT_ID,
              "redirect_uri": REDIRECT_URI,
              "scope": "openid email",
              "state": state,
              "nonce": nonce,
              "code_challenge": code_challenge,
              "code_challenge_method": "S256",
              "client_assertion_type": JWT_BEARER,
              "client_assertion": client_assertion(),
          },
      )
      response.raise_for_status()  # on an error, do not redirect the browser

      return {
          "state": state,
          "nonce": nonce,
          "code_verifier": code_verifier,
          "request_uri": response.json()["request_uri"],  # valid for 600 seconds
      }


  par = push_authorization_request()  # on each click, store it in the user's session
  ```

  ```typescript TypeScript
  // Call this on each click, and store the result in the user's session.
  async function pushAuthorizationRequest() {
    const state = randomBytes(32).toString("base64url");
    const nonce = randomBytes(32).toString("base64url");
    const codeVerifier = randomBytes(64).toString("base64url");

    // On an error, do not redirect the browser
    const response = await postJson("/v1/oauth/par", {
      response_type: "code",
      client_id: CLIENT_ID,
      redirect_uri: REDIRECT_URI,
      scope: "openid email",
      state,
      nonce,
      code_challenge: createHash("sha256").update(codeVerifier).digest("base64url"),
      code_challenge_method: "S256",
      client_assertion_type: JWT_BEARER,
      client_assertion: await clientAssertion()
    });

    // The request URI is valid for 600 seconds
    return { state, nonce, codeVerifier, requestUri: response.request_uri as string };
  }
  ```

  ```csharp C#
  // Call this on each click, and store the result in the user's session.
  async Task<Dictionary<string, string>> PushAuthorizationRequest()
  {
      var state = RandomValue(32);
      var nonce = RandomValue(32);
      var codeVerifier = RandomValue(64);

      // On an error, do not redirect the browser
      var response = await PostJson(
          "/v1/oauth/par",
          new()
          {
              ["response_type"] = "code",
              ["client_id"] = ClientId,
              ["redirect_uri"] = RedirectUri,
              ["scope"] = "openid email",
              ["state"] = state,
              ["nonce"] = nonce,
              ["code_challenge"] = CodeChallenge(codeVerifier),
              ["code_challenge_method"] = "S256",
              ["client_assertion_type"] = JwtBearer,
              ["client_assertion"] = await ClientAssertion(),
          }
      );

      return new()
      {
          ["state"] = state,
          ["nonce"] = nonce,
          ["code_verifier"] = codeVerifier,
          ["request_uri"] = response.GetProperty("request_uri").GetString()!, // valid for 600 seconds
      };
  }
  ```

  ```go Go
  // Call this on each click, and store the result in the user's session.
  func pushAuthorizationRequest() (signIn, error) {
  	state := rand.Text()
  	nonce := rand.Text()
  	codeVerifier := rand.Text() + rand.Text() // PKCE needs at least 43 characters
  	assertion, err := clientAssertion()
  	if err != nil {
  		return signIn{}, err
  	}

  	var result struct {
  		RequestURI string `json:"request_uri"` // valid for 600 seconds
  	}
  	err = postJSON("/v1/oauth/par", map[string]string{
  		"response_type":         "code",
  		"client_id":             clientID,
  		"redirect_uri":          redirectURI,
  		"scope":                 "openid email",
  		"state":                 state,
  		"nonce":                 nonce,
  		"code_challenge":        codeChallenge(codeVerifier),
  		"code_challenge_method": "S256",
  		"client_assertion_type": jwtBearer,
  		"client_assertion":      assertion,
  	}, &result)
  	if err != nil {
  		return signIn{}, err // do not redirect the browser
  	}

  	return signIn{
  		State:        state,
  		Nonce:        nonce,
  		CodeVerifier: codeVerifier,
  		RequestURI:   result.RequestURI,
  	}, nil
  }
  ```

  ```java Java
  // Call this on each click, and store the result in the user's session.
  Map<String, String> pushAuthorizationRequest() throws Exception {
      var state = randomValue(32);
      var nonce = randomValue(32);
      var codeVerifier = randomValue(64);

      // On an error, do not redirect the browser
      var response = postJson("/v1/oauth/par", Map.of(
          "response_type", "code",
          "client_id", CLIENT_ID,
          "redirect_uri", REDIRECT_URI,
          "scope", "openid email",
          "state", state,
          "nonce", nonce,
          "code_challenge", codeChallenge(codeVerifier),
          "code_challenge_method", "S256",
          "client_assertion_type", JWT_BEARER,
          "client_assertion", clientAssertion()));

      return Map.of(
          "state", state,
          "nonce", nonce,
          "code_verifier", codeVerifier,
          "request_uri", response.get("request_uri").asText()); // valid for 600 seconds
  }
  ```

  ```php PHP
  /**
   * Call this on each click, and store the result in the user's session.
   *
   * @return array<string, string>
   */
  function pushAuthorizationRequest(): array
  {
      $state = base64Url(random_bytes(32));
      $nonce = base64Url(random_bytes(32));
      $codeVerifier = base64Url(random_bytes(64));

      // On an error, do not redirect the browser
      /** @var array{request_uri: string} $response */
      $response = postJson('/v1/oauth/par', [
          'response_type' => 'code',
          'client_id' => CLIENT_ID,
          'redirect_uri' => REDIRECT_URI,
          'scope' => 'openid email',
          'state' => $state,
          'nonce' => $nonce,
          'code_challenge' => base64Url(hash('sha256', $codeVerifier, binary: true)),
          'code_challenge_method' => 'S256',
          'client_assertion_type' => JWT_BEARER,
          'client_assertion' => clientAssertion(),
      ]);

      return [
          'state' => $state,
          'nonce' => $nonce,
          'code_verifier' => $codeVerifier,
          'request_uri' => $response['request_uri'], // valid for 600 seconds
      ];
  }
  ```

  ```ruby Ruby
  # Call this on each click, and store the result in the user's session.
  def push_authorization_request
    state = SecureRandom.urlsafe_base64(32)
    nonce = SecureRandom.urlsafe_base64(32)
    code_verifier = SecureRandom.urlsafe_base64(64)

    # On an error, do not redirect the browser
    response = post_json("/v1/oauth/par", {
      response_type: "code",
      client_id: CLIENT_ID,
      redirect_uri: REDIRECT_URI,
      scope: "openid email",
      state:,
      nonce:,
      code_challenge: code_challenge(code_verifier),
      code_challenge_method: "S256",
      client_assertion_type: JWT_BEARER,
      client_assertion:
    })

    # The request URI is valid for 600 seconds
    {
      "state" => state,
      "nonce" => nonce,
      "code_verifier" => code_verifier,
      "request_uri" => response.fetch("request_uri")
    }
  end
  ```
</CodeGroup>

`auth.claude.com` responds with HTTP 201:

```json
{
  "request_uri": "urn:ietf:params:oauth:request_uri:EXAMPLE",
  "expires_in": 600
}
```

Redirect the browser with the client ID and the `request_uri`:

<CodeGroup exclude="shell:cURL, shell:CLI">
  <CodeGroupItem language="cURL">
    Build this URL with your application’s code.
  </CodeGroupItem>

  <CodeGroupItem language="CLI">
    Build this URL with your application’s code.
  </CodeGroupItem>

  ```python Python
  def authorize_url(par: dict) -> str:
      query = urlencode({"client_id": CLIENT_ID, "request_uri": par["request_uri"]})
      return f"{AUTH}/oauth/authorize?{query}"


  redirect_to = authorize_url(par)  # answer the click with a 302 to this URL
  ```

  ```typescript TypeScript
  // Answer the click with a 302 to this URL
  function authorizeUrl(par: { requestUri: string }) {
    const query = new URLSearchParams({ client_id: CLIENT_ID, request_uri: par.requestUri });
    return `${AUTH}/oauth/authorize?${query}`;
  }
  ```

  ```csharp C#
  // Answer the click with a 302 to this URL
  string AuthorizeUrl(Dictionary<string, string> par) =>
      AuthorizeEndpoint(new() { ["client_id"] = ClientId, ["request_uri"] = par["request_uri"] });
  ```

  ```go Go
  // Answer the click with a 302 to this URL
  func authorizeURL(par signIn) string {
  	query := url.Values{"client_id": {clientID}, "request_uri": {par.RequestURI}}
  	return auth + "/oauth/authorize?" + query.Encode()
  }
  ```

  ```java Java
  // Answer the click with a 302 to this URL
  String authorizeUrl(Map<String, String> par) {
      return authorizeEndpoint(Map.of("client_id", CLIENT_ID, "request_uri", par.get("request_uri")));
  }
  ```

  ```php PHP
  /**
   * Answer the click with a 302 to this URL.
   *
   * @param array<string, string> $par
   */
  function authorizeUrl(array $par): string
  {
      $query = http_build_query(['client_id' => CLIENT_ID, 'request_uri' => $par['request_uri']]);

      return AUTH . "/oauth/authorize?{$query}";
  }
  ```

  ```ruby Ruby
  # Answer the click with a 302 to this URL
  def authorize_url(par)
    query = URI.encode_www_form(client_id: CLIENT_ID, request_uri: par.fetch("request_uri"))
    "#{AUTH}/oauth/authorize?#{query}"
  end
  ```
</CodeGroup>

Steps 2 to 4 use the `state`, `nonce`, and code verifier that you stored.

### If you need a refresh token

A refresh gives your app a new ID token without sending the user back to Claude. To get a refresh token, follow these steps:

1. On the app’s **Permissions** tab, turn on **Offline access**.
2. In Step 1, add `offline_access` to `scope`. The approval page then asks the user to let your app keep this access without signing in again.
3. In Step 3, keep the `refresh_token` that the response adds. In Step 5, store it with the user’s `sub` in place of any earlier one.

To use it, see [Refresh rules](https://platform.claude.com/docs/en/manage-claude/oauth-apps/sign-in-with-claude-scopes-tokens-and-claims#refresh-rules) and [ID tokens from a refresh](https://platform.claude.com/docs/en/manage-claude/oauth-apps/sign-in-with-claude-scopes-tokens-and-claims#id-tokens-from-a-refresh). The token belongs to a [sign-in connection](https://platform.claude.com/docs/en/manage-claude/oauth-apps/sign-in-with-claude-connections), which you or the user can end.
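
Storing the token in place of any earlier one could look like this sketch. SQLite, the table name, and the function name are assumptions. The sketch stores the token as plain text to stay short, so protect it as you would any other credential.

```python
import sqlite3

SCOPE = "openid email offline_access"  # send this as scope in Step 1

db = sqlite3.connect(":memory:")  # assumed storage, for illustration only
db.execute(
    "CREATE TABLE refresh_tokens (sub TEXT PRIMARY KEY, refresh_token TEXT NOT NULL)"
)


def store_refresh_token(sub: str, token_response: dict) -> None:
    """Hypothetical helper. Keeps at most one refresh token per sub."""
    refresh_token = token_response.get("refresh_token")
    if not refresh_token:
        return  # the response has no token, so leave the stored row as it is
    with db:  # commits on success and rolls back on an error
        db.execute(
            "INSERT OR REPLACE INTO refresh_tokens (sub, refresh_token) VALUES (?, ?)",
            (sub, refresh_token),
        )
```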

## Next steps

<CardGroup cols={2}>
  <Card title="Set up and publish your sign-in app" icon="rocket" href="https://platform.claude.com/docs/en/manage-claude/oauth-apps/sign-in-with-claude-setup#manage-test-users">
    Add test users, and then publish the app so that any Claude user can sign in
  </Card>

  <Card title="Let people sign up from your connector" icon="link" href="https://platform.claude.com/docs/en/manage-claude/oauth-apps/sign-in-from-your-connector">
    Run these steps on your connector’s authorization server
  </Card>
</CardGroup>