---
title: Let people sign in with Claude
url: https://platform.claude.com/docs/en/manage-claude/oauth-apps/sign-in-with-claude
description: Let your users sign up for or sign in to your application with Claude, from your connector or from your app or website.
---

<Warning>
  Signing in with Claude is a Beta Service: prerelease software provided under your agreement with Anthropic, such as the [Commercial Terms of Service](https://www.anthropic.com/legal/commercial-terms), and the [Service Specific Terms](https://www.anthropic.com/legal/service-specific-terms). Endpoints, parameters, and behavior can change during the beta. It might not be suitable for production use.
</Warning>

Add Claude as a sign-in option so that Claude users can become your users. They sign up or sign in with their Claude account, from your connector in Claude or from your app or website. You receive an identifier for their account and the name and email address that they agree to share, never their Claude credentials.

## Why add Claude as a sign-in option

Signing in with Claude helps you do the following:

* **Acquire new users:** People sign up from inside Claude when they add a connector with a [Verified listing](https://claude.com/docs/connectors/verification#list-your-own-connector).
* **Reduce drop-off at sign-up:** New users sign up with their Claude account instead of creating a separate login.
* **Offer one login everywhere:** The same account works from your connector and from your app or website.

To let customers pay for the Claude usage in your product, use [Linked billing](https://platform.claude.com/docs/en/manage-claude/oauth-apps/linked-billing), a separate feature.

## How signing in with Claude works

You register one OAuth app, and both your connector and your product use it. A sign-in works like this:

1. Your user chooses Claude, from your connector or from your login page, and signs in to Claude.
2. Claude’s approval page displays your app’s name and what it asks for: an identifier for the user’s account and, if you request them, their email address and name.
3. The user approves the request, and the browser returns to your server with an authorization code.
4. Your app exchanges the code for a signed ID token that contains those details.
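
The following minimal sketch shows the checks your server might run in steps 3 and 4. It assumes the standard OAuth 2.0 callback parameters (`code`, `state`, `error`) and standard OIDC claim names (`iss`, `aud`, `exp`, `nonce`, `sub`, `email`, `name`). The function and class names are hypothetical, and the sketch doesn’t verify the token’s signature.

```python
import hmac
import time
from urllib.parse import parse_qs, urlsplit


class SignInError(Exception):
    """Hypothetical error for a callback or ID token that must be rejected."""


def read_callback(callback_url, expected_state):
    """Step 3: return the authorization code from the redirect to your server."""
    # Assumption: standard OAuth 2.0 query parameter names.
    params = parse_qs(urlsplit(callback_url).query)
    state = params.get("state", [""])[0]
    # The state ties this callback to the browser session that started it.
    if not expected_state or not hmac.compare_digest(
        state.encode(), expected_state.encode()
    ):
        raise SignInError("state mismatch")
    if "error" in params:
        raise SignInError(params["error"][0])
    if "code" not in params:
        raise SignInError("missing code")
    return params["code"][0]


def check_claims(claims, issuer, client_id, nonce, now=None):
    """Step 4: check the claims of an ID token whose signature is already verified."""
    # Assumption: standard OIDC claim names.
    now = time.time() if now is None else now
    aud = claims.get("aud")
    audiences = aud if isinstance(aud, list) else [aud]  # aud is a string or a list
    if claims.get("iss") != issuer:
        raise SignInError("wrong issuer")
    if client_id not in audiences:
        raise SignInError("wrong audience")
    if claims.get("exp", 0) <= now:
        raise SignInError("token expired")
    if claims.get("nonce") != nonce:
        raise SignInError("nonce mismatch")
    if not claims.get("sub"):
        raise SignInError("missing subject")
    # Email and name are optional: they appear only if you requested them.
    return {"sub": claims["sub"], "email": claims.get("email"), "name": claims.get("name")}
```

Verify the signature with a maintained JWT or OIDC library before you call `check_claims`. Claims from an unverified token can be forged.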

For a sign-in that asks only for the account identifier, email address, and name, the user [doesn’t need a Claude organization](https://platform.claude.com/docs/en/manage-claude/oauth-apps/sign-in-with-claude-scopes-tokens-and-claims#scopes) unless the app is limited to your organization. Approving the sign-in doesn’t let your app use Claude on the user’s behalf or bill them.
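
As a small sketch, an identity-only request might build its scope like this. It assumes the standard OIDC scope names `openid`, `email`, and `profile`, so confirm the exact values in the scopes reference. The `build_scope` helper is hypothetical.

```python
def build_scope(want_email=False, want_name=False):
    """Hypothetical helper: return the space-separated scope for a sign-in."""
    # Assumption: standard OIDC scope names.
    scopes = ["openid"]  # always present; yields the account identifier
    if want_email:
        scopes.append("email")
    if want_name:
        scopes.append("profile")  # the standard OIDC scope that covers the name
    return " ".join(scopes)


print(build_scope(want_email=True, want_name=True))  # prints "openid email profile"
```

Requesting only the details your product uses keeps the approval page short.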

Signing in with Claude uses [Claude Platform OAuth](https://platform.claude.com/docs/en/manage-claude/oauth-apps/overview). Each sign-in is an OpenID Connect (OIDC) authorization code flow with Proof Key for Code Exchange (PKCE), and Anthropic is the OpenID provider.
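
The following sketch shows how an OIDC authorization code request with PKCE generally starts. It assumes the `S256` challenge method and the standard OAuth 2.0 and OIDC parameter names. The endpoint URL is a placeholder, and the function names are hypothetical. Use the real values from the endpoints reference.

```python
import base64
import hashlib
import secrets
from urllib.parse import urlencode

# Placeholder, not a real endpoint.
AUTHORIZATION_ENDPOINT = "https://idp.example.com/authorize"


def s256_challenge(verifier):
    """Return BASE64URL(SHA256(verifier)) without padding, as RFC 7636 defines."""
    digest = hashlib.sha256(verifier.encode("ascii")).digest()
    return base64.urlsafe_b64encode(digest).rstrip(b"=").decode("ascii")


def start_sign_in(client_id, redirect_uri, scope="openid"):
    """Hypothetical helper: return the URL to visit and the values to keep."""
    session = {
        "state": secrets.token_urlsafe(32),  # compared on the callback
        "nonce": secrets.token_urlsafe(32),  # compared against the ID token
        "code_verifier": secrets.token_urlsafe(32),  # 43 characters, the minimum length
    }
    # Assumption: standard parameter names and the S256 method.
    query = urlencode({
        "response_type": "code",
        "client_id": client_id,
        "redirect_uri": redirect_uri,
        "scope": scope,
        "state": session["state"],
        "nonce": session["nonce"],
        "code_challenge": s256_challenge(session["code_verifier"]),
        "code_challenge_method": "S256",
    })
    return f"{AUTHORIZATION_ENDPOINT}?{query}", session
```

Only the challenge goes in the URL. The verifier stays in your server’s session until the code exchange, so someone who intercepts the code can’t redeem it without the verifier.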

<Card title="Set up your sign-in app" icon="settings" href="https://platform.claude.com/docs/en/manage-claude/oauth-apps/sign-in-with-claude-setup">
  Register your product as an OAuth app and get its client ID
</Card>

## Let people sign up from your connector

When someone adds your connector from its listing or from a suggestion in a chat, a dialog box in Claude offers **Continue with Claude**. Your connector’s authorization server, which handles its login, then signs the person in with Claude and creates their account. They return to Claude with the connection in place.
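
One way to picture this is that your authorization server holds Claude’s request, runs the sign-in, and then answers the held request. The following in-memory sketch shows only that bookkeeping. The class, its methods, and the account ID format are hypothetical, and it assumes that Claude’s request uses the standard OAuth 2.0 `redirect_uri` and `state` parameters.

```python
import secrets
from urllib.parse import urlencode


class ConnectorAuthServer:
    """Hypothetical in-memory model of a connector's authorization server."""

    def __init__(self, allowed_redirect_uris):
        self.allowed_redirect_uris = set(allowed_redirect_uris)
        self.pending = {}  # sign-in state -> held connector request
        self.accounts = {}  # ID token subject -> your account ID
        self.codes = {}  # your authorization code -> (account ID, held request)

    def begin(self, request):
        """Hold the incoming request and return the state for the sign-in."""
        # Assumption: the request carries standard redirect_uri and state values.
        if request["redirect_uri"] not in self.allowed_redirect_uris:
            raise ValueError("unregistered redirect_uri")
        sign_in_state = secrets.token_urlsafe(32)
        self.pending[sign_in_state] = dict(request)
        return sign_in_state

    def finish(self, sign_in_state, subject):
        """After the ID token is verified, return the redirect back to Claude."""
        request = self.pending.pop(sign_in_state)  # single use; KeyError on replay
        # Reuse the existing account for this subject, or create one.
        account_id = self.accounts.setdefault(subject, f"acct_{len(self.accounts) + 1}")
        code = secrets.token_urlsafe(32)
        self.codes[code] = (account_id, request)
        separator = "&" if "?" in request["redirect_uri"] else "?"
        query = urlencode({"code": code, "state": request["state"]})
        return f"{request['redirect_uri']}{separator}{query}"
```

The sketch uses two separate `state` values: the one from Claude’s request, which goes back unchanged, and a new one for the sign-in. A real server also needs expiry for held requests and a way to bind the sign-in state to the browser, such as a cookie.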

The dialog box stays off for your listing until you [ask Anthropic to turn it on](https://platform.claude.com/docs/en/manage-claude/oauth-apps/sign-in-from-your-connector-test#turn-on-the-dialog-box).

For the benefits and what your users see, read [Add Claude as a sign-in option for your connector](https://claude.com/docs/connectors/building/sign-in-with-claude). To build the flow, follow [Let people sign up from your connector](https://platform.claude.com/docs/en/manage-claude/oauth-apps/sign-in-from-your-connector).

## Let people sign in from your product

Add a [Claude sign-in button](https://platform.claude.com/docs/en/manage-claude/oauth-apps/buttons#sign-in-with-claude) to your login page. When a user clicks it, your app sends them to Claude, exchanges the returned code for an ID token, and finds or creates their account. For the steps and code samples, follow [How to sign users in](https://platform.claude.com/docs/en/manage-claude/oauth-apps/sign-in-with-claude-flow).
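
The following minimal sketch covers the code exchange and the account lookup. It puts the token request fields in a JSON body with a client assertion, and it reads the standard OIDC claims `iss`, `sub`, `email`, and `name`. The table and function names are hypothetical.

```python
import json
import sqlite3
from urllib.request import Request

TOKEN_ENDPOINT = "https://auth.claude.com/v1/oauth/token"
JWT_BEARER = "urn:ietf:params:oauth:client-assertion-type:jwt-bearer"


def build_token_request(code, code_verifier, client_id, redirect_uri, client_assertion):
    """Hypothetical helper: build (but don't send) the code exchange request."""
    body = json.dumps({
        "grant_type": "authorization_code",
        "code": code,
        "redirect_uri": redirect_uri,  # same value as in the authorization request
        "client_id": client_id,
        "code_verifier": code_verifier,
        "client_assertion_type": JWT_BEARER,
        "client_assertion": client_assertion,
    }).encode("utf-8")
    headers = {"Content-Type": "application/json"}
    return Request(TOKEN_ENDPOINT, data=body, headers=headers, method="POST")


def create_schema(db):
    """Create a hypothetical users table with one row per issuer and subject."""
    db.execute(
        "CREATE TABLE IF NOT EXISTS users ("
        "id INTEGER PRIMARY KEY, issuer TEXT NOT NULL, subject TEXT NOT NULL, "
        "email TEXT, name TEXT, UNIQUE (issuer, subject))"
    )


def find_or_create_user(db, claims):
    """Return the user ID for the claims of a verified ID token."""
    key = (claims["iss"], claims["sub"])
    # The UNIQUE constraint turns this insert into a no-op for returning users.
    db.execute(
        "INSERT OR IGNORE INTO users (issuer, subject, email, name) VALUES (?, ?, ?, ?)",
        (*key, claims.get("email"), claims.get("name")),
    )
    db.commit()
    row = db.execute(
        "SELECT id FROM users WHERE issuer = ? AND subject = ?", key
    ).fetchone()
    return row[0]


db = sqlite3.connect(":memory:")
create_schema(db)
```

The lookup uses `iss` and `sub` instead of the email address because OpenID Connect treats that pair as the stable identifier for a user. An email address can change.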

To get new ID tokens later, for example to check that the user’s access hasn’t ended, request [offline access](https://platform.claude.com/docs/en/manage-claude/oauth-apps/sign-in-with-claude-flow#refresh-token). A sign-in with offline access creates a [sign-in connection](https://platform.claude.com/docs/en/manage-claude/oauth-apps/sign-in-with-claude-connections), which you or the user can end.
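
A periodic access check might look like the following sketch. It sends the `refresh_token` grant with a client assertion, reads the `id_token` field from a successful response, and treats an `invalid_grant` error as a sign that the person must sign in again. `Connection` and `refresh_id_token` are hypothetical, and `post_json` stands in for your HTTP call to the token endpoint.

```python
from dataclasses import dataclass

JWT_BEARER = "urn:ietf:params:oauth:client-assertion-type:jwt-bearer"


@dataclass
class Connection:
    """Hypothetical record of one user's sign-in connection."""

    refresh_token: str
    active: bool = True


def refresh_id_token(connection, client_id, client_assertion, post_json):
    """Return a new ID token, or None if the user must sign in again.

    post_json is a hypothetical callable: it posts the fields as JSON to the
    token endpoint and returns (HTTP status, parsed JSON body).
    """
    status, body = post_json({
        "grant_type": "refresh_token",
        "refresh_token": connection.refresh_token,
        "client_id": client_id,
        "client_assertion_type": JWT_BEARER,
        "client_assertion": client_assertion,
    })
    if status == 200:
        # Save the newest refresh token.
        connection.refresh_token = body["refresh_token"]
        return body["id_token"]
    if body.get("error") == "invalid_grant":
        # Sign the person in again.
        connection.active = False
        return None
    # Any other failure might be temporary, so leave the connection active.
    raise RuntimeError(f"refresh failed with status {status}")
```

Treating only `invalid_grant` as final means that a temporary server error doesn’t sign the user out.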

## Open your app to any Claude user

A new app starts in testing, where only its test users can sign in. To let other people sign in, publish the app so that Anthropic can review it. See [Publish the app for review](https://platform.claude.com/docs/en/manage-claude/oauth-apps/sign-in-with-claude-setup#publish-the-app).

## Considerations

Check these points before you build:

* **Your organization:** You need a Claude Console organization on the first-party Claude API (`api.anthropic.com`). See the [setup requirements](https://platform.claude.com/docs/en/manage-claude/oauth-apps/sign-in-with-claude-setup#prerequisites).
* **Your users:** Some people in Claude Enterprise organizations [can’t sign in with Claude](https://platform.claude.com/docs/en/manage-claude/oauth-apps/sign-in-with-claude-scopes-tokens-and-claims#errors), even if they signed up that way earlier. Give every account another way to log in.
* **Your connector’s reach:** Some people, such as members of Claude Enterprise organizations and people on the Claude mobile apps, [never see the dialog box](https://platform.claude.com/docs/en/manage-claude/oauth-apps/sign-in-from-your-connector-test#when-claude-doesnt-send-the-parameter).
* **Your apps:** If a desktop, mobile, or CLI app [waits for the sign-in’s result](https://platform.claude.com/docs/en/manage-claude/oauth-apps/sign-in-with-claude-flow#if-an-app-starts-the-sign-in), don’t let it get the result from your back end, such as by polling. Someone else could start a sign-in, get your user to approve it, and then collect the result to sign in as that user.
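
For the last point, one general alternative to polling is to send the result through the browser that approved the sign-in. The following sketch borrows the loopback redirect pattern for native apps from RFC 8252 and pairs it with a one-time code. It isn’t taken from the linked guide. The function names, the `handoff_code` parameter, the `/done` path, and the 60-second lifetime are all hypothetical.

```python
import base64
import hashlib
import hmac
import secrets
import time
from urllib.parse import urlencode

HANDOFF_LIFETIME_SECONDS = 60  # hypothetical value
_handoffs = {}  # one-time code -> (user ID, app's challenge, expiry time)


def challenge_for(verifier):
    """Hash a secret that the app generated when it started the sign-in."""
    digest = hashlib.sha256(verifier.encode()).digest()
    return base64.urlsafe_b64encode(digest).rstrip(b"=").decode("ascii")


def redirect_to_app(user_id, app_challenge, port):
    """Back end: return the URL that the approving browser is redirected to."""
    code = secrets.token_urlsafe(32)
    _handoffs[code] = (user_id, app_challenge, time.time() + HANDOFF_LIFETIME_SECONDS)
    # The loopback address reaches only the device that runs this browser.
    # The /done path and handoff_code parameter are hypothetical.
    return f"http://127.0.0.1:{int(port)}/done?" + urlencode({"handoff_code": code})


def redeem(code, verifier):
    """Back end: return the user ID if the app holds both the code and the secret."""
    entry = _handoffs.pop(code, None)  # removed on the first attempt, pass or fail
    if entry is None:
        return None
    user_id, challenge, expires_at = entry
    if time.time() > expires_at:
        return None
    if not hmac.compare_digest(challenge_for(verifier), challenge):
        return None
    return user_id
```

Someone who starts a sign-in on another device holds the secret but never receives the code, because the code goes only to the device where the user approved. A loopback address suits desktop and CLI apps. Mobile apps typically use an app-claimed link instead.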

## Reference

<CardGroup cols={2}>
  <Card title="Sign-in scopes, tokens, and claims" icon="book" href="https://platform.claude.com/docs/en/manage-claude/oauth-apps/sign-in-with-claude-scopes-tokens-and-claims">
    The values that sign-in requests and ID tokens use
  </Card>

  <Card title="OAuth endpoints and parameters" icon="book" href="https://platform.claude.com/docs/en/manage-claude/oauth-apps/endpoints-and-parameters">
    Endpoints, client authentication, and errors
  </Card>
</CardGroup>