---
title: Let people sign up from your connector
url: https://platform.claude.com/docs/en/manage-claude/oauth-apps/sign-in-from-your-connector
description: Let new users sign up for your application while they add your connector in Claude.
---

<Warning>
  Signing in with Claude is a Beta Service: prerelease software provided under your agreement with Anthropic, such as the [Commercial Terms of Service](https://www.anthropic.com/legal/commercial-terms), and the [Service Specific Terms](https://www.anthropic.com/legal/service-specific-terms). Endpoints, parameters, and behavior can change during the beta. It might not be suitable for production use.
</Warning>

New users can [sign up with Claude](https://platform.claude.com/docs/en/manage-claude/oauth-apps/sign-in-with-claude) while they add your connector. When someone adds it from the [Connectors Directory](https://claude.com/docs/connectors/directory) or a [chat suggestion](https://claude.com/docs/connectors/building/directory-vs-custom#suggested-connectors), a dialog box offers **Continue with Claude**.

For the benefits and what your users see, start with [Add Claude as a sign-in option for your connector](https://claude.com/docs/connectors/building/sign-in-with-claude). This page covers what you build.

## How sign-up from your connector works

The flow starts with the person’s choice in Claude’s dialog box:

* **Continue with Claude** adds the parameter `idp_hint=claude` to the request that Claude sends you. The parameter asks you to sign the person in with Claude and skip your login form.
* **Use a different login** leaves the parameter out.

Signing in with Claude takes two separate requests. The second starts and finishes while the first is still open:

* **Claude’s request** goes to your authorization server and asks for access to the person’s account with you.
* **Your sign-in request** goes to `auth.claude.com` and asks who the person is. They approve it on Claude’s approval page.

Claude’s request is the same from [every place that displays the dialog box](https://claude.com/docs/connectors/building/sign-in-with-claude#where-claude-offers-the-sign-in-option), so one implementation covers them all.

## Before you begin

You need all of the following:

* A remote connector whose listing has **Authentication requirement** set to **Always required**.
* No form in Claude before the connector connects, such as a region picker or a field for a server URL.
* A [Verified listing](https://claude.com/docs/connectors/verification#list-your-own-connector) for that connector, not a Community listing. The listing must be published and have one server address.
* The Admin role in a [Claude Console organization](https://platform.claude.com/docs/en/manage-claude/oauth-apps/sign-in-with-claude-setup#prerequisites).
* A homepage on a [domain that you can prove you control](https://platform.claude.com/docs/en/manage-claude/oauth-apps/sign-in-with-claude-setup#check-the-app-first).
* Control of your authorization endpoint and login page, even if a vendor hosts them.
* For a [confidential client](https://platform.claude.com/docs/en/manage-claude/oauth-apps/sign-in-with-claude-setup#choose-a-client-type), a way for your authorization server to [authenticate as your app](https://platform.claude.com/docs/en/manage-claude/oauth-apps/endpoints-and-parameters#client-authentication), such as a client secret or client assertions from AWS, Google Cloud, or Kubernetes.
* A permission screen: the page where a person allows an OAuth client, such as Claude, to access their account with you.
* A test server: a copy of your connector and its authorization server that your listing doesn’t use.
* For testing and review, a Console Admin who [manages your listing](https://platform.claude.com/docs/en/manage-claude/oauth-apps/sign-in-from-your-connector-test#before-you-begin) on claude.ai with the same Claude account.

## Step 1: Set up your OAuth app

Use one OAuth app in the Claude Console for both your product and your connector. Each app gives a person a different identifier (`sub`), so two apps can lead to two accounts for the same person. To get the app ready for your connector, follow these steps:

<Steps>
  <Step title="Open or create the app">
    Use the first case that fits:

    * If your product already supports signing in with Claude, open that app, even if you have a separate app for Linked billing.
    * Otherwise, [create an app that is a confidential client](https://platform.claude.com/docs/en/manage-claude/oauth-apps/sign-in-with-claude-setup).
  </Step>

  <Step title="Add the redirect URI">
    <Warning>
      On a live app, a new redirect URI can start a review, which can limit sign-in to test users. First, see [Change a live app](https://platform.claude.com/docs/en/manage-claude/oauth-apps/sign-in-with-claude-setup#change-a-live-app).
    </Warning>

    On the **Settings** tab, add a redirect URI that points to your authorization server, unless a registered URI already does. Click **Save changes**.
  </Step>

  <Step title="Set up client authentication">
    For a confidential client, [set up client authentication](https://platform.claude.com/docs/en/manage-claude/oauth-apps/sign-in-with-claude-setup#set-up-client-authentication) so that it accepts your authorization server too.
  </Step>

  <Step title="Set who can sign in">
    Check the **Who can link** setting on the **Settings** tab:

    * **Limited to your organization:** Opening the app to other people can stop members who aren’t test users from signing in until Anthropic approves it. To go ahead, [open the app to other people](https://platform.claude.com/docs/en/manage-claude/oauth-apps/sign-in-with-claude-setup#open-an-organization-app).
    * **Test users only:** [Add your test users](https://platform.claude.com/docs/en/manage-claude/oauth-apps/sign-in-with-claude-setup#manage-test-users).
  </Step>
</Steps>

### Create a test app

For your test server, create a separate app of the same client type and set it up the same way. Use the test server’s redirect URI, and give the test server the test app’s client ID. You don’t need to publish the test app.

## Step 2: Add a Claude button to your login page

Add a [Claude sign-in button](https://platform.claude.com/docs/en/manage-claude/oauth-apps/buttons#sign-in-with-claude) next to your other options. People who signed up with Claude have no password with you, so they need this button when they come back. [Some people never see the dialog box](https://platform.claude.com/docs/en/manage-claude/oauth-apps/sign-in-from-your-connector-test#when-claude-doesnt-send-the-parameter), so keep the page working for them. Also, [plan for people who lose access to Claude](https://platform.claude.com/docs/en/manage-claude/oauth-apps/sign-in-with-claude-flow#lost-access).

### Optional: Add a Continue with Claude page

When Claude sends `idp_hint=claude`, you can redirect the person straight to Claude’s approval page. If you want them to see your site first, show a page with one button that uses any of the [allowed phrases](https://platform.claude.com/docs/en/manage-claude/oauth-apps/buttons#sign-in-with-claude). Name your product on it because people might arrive from a plugin (a bundle of connectors and tools) that you didn’t publish.
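
The following minimal sketch shows what such a page might contain. The function name, the `/login/claude` path, and the `request_key` field are hypothetical; `request_key` stands for the random value that Step 3 has you carry in your pages. Check the button text and styling against the allowed phrases before you use them.

```python
from html import escape


def continue_page(product_name: str, request_key: str) -> str:
    """Return a one-button page that names your product (hypothetical helper)."""
    # Escape both values because they are placed inside HTML.
    name = escape(product_name)
    key = escape(request_key)
    # Assumption: /login/claude is your route that sends your sign-in request.
    return f"""<!doctype html>
<html lang="en">
  <head>
    <meta charset="utf-8">
    <title>Sign in to {name}</title>
  </head>
  <body>
    <h1>Sign in to {name}</h1>
    <form method="post" action="/login/claude">
      <input type="hidden" name="request_key" value="{key}">
      <button type="submit">Continue with Claude</button>
    </form>
  </body>
</html>"""
```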

## Step 3: Handle Claude’s request

If the person clicked **Continue with Claude**, Claude sends the browser to your authorization endpoint with `idp_hint=claude`. Here, `CLAUDE_CLIENT_ID` is the client ID that your server uses for Claude, not your OAuth app’s client ID:

```text wrap
https://auth.example.com/authorize?response_type=code&client_id=CLAUDE_CLIENT_ID&...&idp_hint=claude
```
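
One way to read the parameter is sketched here with the Python standard library. The function name is hypothetical, and treating a repeated `idp_hint` as absent is an assumption of this sketch. The result should only pick which page comes first, because it says nothing about who sent the request.

```python
from urllib.parse import parse_qs, urlsplit


def has_claude_hint(url: str) -> bool:
    """Return True if the URL carries exactly one idp_hint=claude (hypothetical helper)."""
    # parse_qs maps each parameter name to a list of its values.
    query = parse_qs(urlsplit(url).query)
    # Assumption: a repeated or different value counts as no hint.
    return query.get("idp_hint") == ["claude"]
```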

To sign the person in and complete the connection, handle each of Claude’s requests in this order:

<Steps>
  <Step title="Save Claude’s request">
    Validate Claude’s request like any other authorization request. Save it and the current time in the browser session under a new random value. Carry that value in your pages so that two open tabs don’t mix up their requests.
  </Step>

  <Step title="Choose what happens first">
    Use the first case that fits:

    * If the person is logged in to your product, skip to your permission screen. You can instead treat them as logged out.
    * If the request has `idp_hint=claude`, send your sign-in request right away, or show your [optional page](https://platform.claude.com/docs/en/manage-claude/oauth-apps/sign-in-from-your-connector#continue-page) first. Act on the parameter only once for each saved request so that the person can’t get stuck in a redirect loop.
    * Otherwise, show your login page. If the person clicks its Claude button, continue to the next step. If they log in another way, skip to your permission screen.
  </Step>

  <Step title="Send your sign-in request">
    Build the request as [Send your user to Claude to sign in](https://platform.claude.com/docs/en/manage-claude/oauth-apps/sign-in-with-claude-flow#start-the-sign-in) describes, with these changes:

    * Send the redirect URI that points to your authorization server.
    * Send the random value as your `state` in place of the one that the sample on that page creates.
    * Store your `nonce` and code verifier under the random value.
    * Don’t reuse any value from Claude’s request.
    * Leave `offline_access` out of `scope` because a new sign-in with it can end your product’s [refresh token for the person](https://platform.claude.com/docs/en/manage-claude/oauth-apps/sign-in-with-claude-scopes-tokens-and-claims#refresh-rules). To get one, request it when the person signs in from your product.
  </Step>

  <Step title="Sign the person in">
    To identify the person when they return, follow these steps:

    1. Find Claude’s request by your `state`, and [check the callback’s `iss`](https://platform.claude.com/docs/en/manage-claude/oauth-apps/sign-in-with-claude-flow#handle-the-callback).
    2. [Exchange the code](https://platform.claude.com/docs/en/manage-claude/oauth-apps/sign-in-with-claude-flow#exchange-the-code-for-tokens) and [validate the ID token](https://platform.claude.com/docs/en/manage-claude/oauth-apps/sign-in-with-claude-flow#validate-the-id-token).
    3. [Look for their account](https://platform.claude.com/docs/en/manage-claude/oauth-apps/sign-in-with-claude-flow#map-the-user-to-your-own-account-data-model) by `sub` and then by email address. A matching address can [require a login first](https://platform.claude.com/docs/en/manage-claude/oauth-apps/sign-in-from-your-connector#handle-other-outcomes).
    4. If they have no account, [present your privacy policy and your own terms](https://platform.claude.com/docs/en/manage-claude/oauth-apps/sign-in-with-claude-flow#sign-in-data) before you create one.

    If your server resets the session at login, carry Claude’s request over to the new session.
  </Step>

  <Step title="Show your sign-up steps">
    For a new account, show your sign-up steps, if you have them, in the same browser session. Keep them short because Claude’s request lasts 30 minutes.
  </Step>

  <Step title="Always show your permission screen">
    Anyone can add `idp_hint=claude` to a URL, so the parameter proves nothing about the person or the OAuth client that sent the request. This screen is where the person can see which client is asking for access, in case it isn’t Claude. Show these details:

    * The client’s name
    * The host of the client’s `redirect_uri`
    * The email address of the person’s account with you
  </Step>

  <Step title="Protect your permission screen">
    Someone can trick a browser into logging in to the wrong account, such as with an emailed sign-in link. The email address on the screen lets the person notice. To make sure that the account they see is the one that connects, add these protections:

    * Make the allow button a `POST` form that your cross-site request forgery (CSRF) protection covers, with a token tied to the session.
    * Put the displayed account’s ID in the form. When the form arrives, continue only if that ID matches the account that’s logged in to this browser’s session. Otherwise, show your login page, or show the screen again for the logged-in account.
    * Don’t let other sites show the screen in a frame.
  </Step>

  <Step title="Complete Claude’s request">
    If you saved Claude’s request less than 30 minutes ago, redirect to its `redirect_uri` with your authorization code and Claude’s `state`. Use status 302 or 303 for any redirect after the form, because a 307 makes the browser resend the form’s contents to the client.
  </Step>
</Steps>
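
The **Save Claude’s request** and **Choose what happens first** steps might look like this minimal sketch. It assumes that the browser session is a dictionary and that you already validated the request. The function names, session keys, and return values are hypothetical.

```python
import secrets
import time


def save_claude_request(session: dict, params: dict) -> str:
    """Save a validated request and return the random value that identifies it."""
    key = secrets.token_urlsafe(32)
    # Assumption: "claude_requests" is your own session key, one entry per tab.
    session.setdefault("claude_requests", {})[key] = {
        "params": dict(params),
        "saved_at": time.time(),
        "hint_used": False,
    }
    return key


def choose_first_step(session: dict, key: str) -> str:
    """Return a hypothetical name for what the person sees first."""
    saved = session["claude_requests"][key]
    if session.get("account_id") is not None:
        return "permission_screen"
    if saved["params"].get("idp_hint") == "claude" and not saved["hint_used"]:
        # Mark the hint as used so that a second visit can't start a redirect loop.
        saved["hint_used"] = True
        return "claude_sign_in"
    return "login_page"


def new_session_at_login(old_session: dict, account_id: str) -> dict:
    """Start a fresh session that keeps only the saved requests."""
    return {
        "account_id": account_id,
        "claude_requests": dict(old_session.get("claude_requests", {})),
    }
```

Because the used flag lives on the saved request, each tab gets its own single automatic redirect.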
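
The **Send your sign-in request** step could be sketched as follows. The function names are hypothetical, and the `openid email` scope and the PKCE `S256` method are assumptions to check against the sign-in flow page. The authorization URL is a parameter so that you can take the real value from that page.

```python
import base64
import hashlib
import secrets
from urllib.parse import urlencode


def s256_challenge(verifier: str) -> str:
    """Return the PKCE S256 challenge: unpadded base64url of the SHA-256 digest."""
    digest = hashlib.sha256(verifier.encode("ascii")).digest()
    return base64.urlsafe_b64encode(digest).rstrip(b"=").decode("ascii")


def build_sign_in_url(
    saved: dict, key: str, authorize_url: str, client_id: str, redirect_uri: str
) -> str:
    """Build your sign-in request. `saved` is the entry stored under `key`."""
    # Generate new values, and read nothing from Claude's request.
    saved["nonce"] = secrets.token_urlsafe(32)
    saved["code_verifier"] = secrets.token_urlsafe(64)
    query = urlencode({
        "response_type": "code",
        "client_id": client_id,  # Your OAuth app's client ID
        "redirect_uri": redirect_uri,  # Points to your authorization server
        "scope": "openid email",  # Assumption; offline_access is left out
        "state": key,  # The random value that identifies Claude's request
        "nonce": saved["nonce"],
        "code_challenge": s256_challenge(saved["code_verifier"]),
        "code_challenge_method": "S256",  # Assumption
    })
    return f"{authorize_url}?{query}"
```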
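
For the **Sign the person in** step, this sketch covers the callback check and the account lookup. It leaves out the code exchange and assumes that `claims` comes from an ID token that you already validated. The function names, account fields, and return values are hypothetical. Requiring a login on every email match is a cautious assumption, because the linked rules decide when a login is needed.

```python
from typing import Optional


def find_saved_request(
    saved_requests: dict, callback: dict, expected_issuer: str
) -> Optional[dict]:
    """Return the saved request, or None if `state` or `iss` doesn't check out."""
    if callback.get("iss") != expected_issuer:
        return None  # Covers a missing iss and a wrong one
    return saved_requests.get(callback.get("state"))


def match_account(accounts: list, claims: dict) -> tuple:
    """Return (next step, account) for validated ID token claims."""
    # Look up by sub first. Assumption: "claude_sub" is your own field.
    for account in accounts:
        if account.get("claude_sub") == claims["sub"]:
            return ("sign_in", account)
    email = claims.get("email")
    if email:
        for account in accounts:
            if account.get("email") == email:
                # Assumption: always ask for a login before linking the sub.
                return ("require_login", account)
    # No account yet: show the privacy policy and terms before creating one.
    return ("show_terms", None)
```

If your product uses the same redirect URI, check whether the `state` belongs to one of its flows before you treat `None` as an error.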

Your pages might open in a small browser window or a phone’s browser, so check that they work at that size.
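
The last three steps fit together as in this minimal sketch of a permission screen and its form handler. The function names, session keys, form fields, `/authorize/allow` path, and `issue_code` callback are hypothetical. It assumes that your framework routes only `POST` requests to `handle_allow`.

```python
import hmac
from html import escape
from urllib.parse import parse_qsl, urlencode, urlsplit

MAX_AGE_SECONDS = 30 * 60
# Both headers tell browsers not to show the screen in a frame.
NO_FRAME_HEADERS = {
    "Content-Security-Policy": "frame-ancestors 'none'",
    "X-Frame-Options": "DENY",
}


def permission_screen(session: dict, key: str, client_name: str) -> tuple:
    """Return (headers, HTML) for the account that's logged in."""
    params = session["claude_requests"][key]["params"]
    host = escape(urlsplit(params["redirect_uri"]).hostname or "")
    client, email = escape(client_name), escape(session["email"])
    token, account = escape(session["csrf_token"]), escape(session["account_id"])
    request_key = escape(key)
    # The viewport tag makes the page scale to a phone's screen width.
    body = f"""<!doctype html>
<meta name="viewport" content="width=device-width, initial-scale=1">
<title>Allow access</title>
<p>{client} ({host}) wants to access the account {email}.</p>
<form method="post" action="/authorize/allow">
  <input type="hidden" name="csrf_token" value="{token}">
  <input type="hidden" name="account_id" value="{account}">
  <input type="hidden" name="request_key" value="{request_key}">
  <button type="submit">Allow</button>
</form>"""
    return dict(NO_FRAME_HEADERS), body


def handle_allow(session: dict, form: dict, issue_code, now: float) -> tuple:
    """Return (status, redirect URL or a hypothetical page name)."""
    expected = session.get("csrf_token", "")
    sent = form.get("csrf_token", "")
    if not expected or not hmac.compare_digest(expected.encode(), sent.encode()):
        return (403, "error_page")
    account_id = session.get("account_id")
    if account_id is None:
        return (200, "login_page")
    if form.get("account_id") != account_id:
        # The logged-in account changed after the screen was displayed.
        return (200, "permission_screen")
    # Remove the saved request so that it can be completed only once.
    saved = session.get("claude_requests", {}).pop(form.get("request_key"), None)
    if saved is None:
        return (400, "error_page")
    if now - saved["saved_at"] >= MAX_AGE_SECONDS:
        return (200, "reconnect_from_claude")
    params = saved["params"]
    parts = urlsplit(params["redirect_uri"])
    # Keep any query parameters that the redirect URI already has.
    query = parse_qsl(parts.query, keep_blank_values=True)
    query += [("code", issue_code(account_id, params)), ("state", params["state"])]
    # With a 303, the browser follows with GET and doesn't resend the form.
    return (303, parts._replace(query=urlencode(query)).geturl())
```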

### Handle other outcomes

Unless a row says otherwise, a redirect in this table uses the `redirect_uri` and `state` from Claude’s request.

| Outcome | What to do |
| ----- | ----- |
| The email address matches an existing account, and the person must [log in to that account](https://platform.claude.com/docs/en/manage-claude/oauth-apps/sign-in-with-claude-flow#map-the-user-to-your-own-account-data-model) first | Keep Claude’s request and ask for a new login. If they log in to that account, link it and continue at your permission screen. If they log in to another account, don’t link it. |
| You treated a logged-in person as logged out, and they sign in as someone else | You decide which account to use. Log the person in to it, and name it on your permission screen. Don’t store the `sub` on the account that the browser was already logged in to. |
| Your sign-in request returns [`access_denied`](https://platform.claude.com/docs/en/manage-claude/oauth-apps/sign-in-with-claude-scopes-tokens-and-claims#errors) | Keep Claude’s request and show your login page with a way to cancel. If the person cancels, redirect with `error=access_denied`. |
| The person declines on your permission screen | Redirect with `error=access_denied`. |
| Your sign-in request fails for another reason | Keep Claude’s request and offer to try again. If it still fails, redirect with `error=server_error`. |
| The returned `state` matches neither a saved request nor a flow that your product started, or `iss` is missing or wrong | Redirect to an error page on your own site, not to Claude’s `redirect_uri`. |
| You saved Claude’s request more than 30 minutes before the redirect | Don’t redirect, because Claude refuses the redirect after that time. Ask the person to connect again from Claude. |
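
The rows that end the flow without a connection can share one function, as in this minimal sketch. The outcome names, the page paths, and the shape of `saved` are hypothetical. Only the two error codes and the 30-minute limit come from the table.

```python
from typing import Optional
from urllib.parse import parse_qsl, urlencode, urlsplit

MAX_AGE_SECONDS = 30 * 60
# Hypothetical outcome names mapped to the error codes in the table.
ERRORS = {
    "cancelled_on_login_page": "access_denied",
    "declined_permission": "access_denied",
    "retry_failed": "server_error",
}


def failure_destination(outcome: str, saved: Optional[dict], now: float) -> str:
    """Return where to send the browser when the connection doesn't complete."""
    if saved is None or outcome not in ERRORS:
        # Unknown state, bad iss, or an unlisted outcome: stay on your own site.
        return "/sign-in-error"
    if now - saved["saved_at"] >= MAX_AGE_SECONDS:
        # A page on your site that asks the person to connect again from Claude.
        return "/connect-again"
    params = saved["params"]
    parts = urlsplit(params["redirect_uri"])
    query = parse_qsl(parts.query, keep_blank_values=True)
    query += [("error", ERRORS[outcome]), ("state", params["state"])]
    return parts._replace(query=urlencode(query)).geturl()
```

The checks that keep the browser on your site come first, so an unrecognized or expired request never reaches Claude’s `redirect_uri`.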

## Check the result on your test server

Deploy your changes to your test server. You need the following:

* A browser that isn’t logged in to your product
* A Claude account whose email address has no account on the test server and is on the test app’s **Test users** list

To check the flow, follow these steps:

<Steps>
  <Step title="Connect the test server">
    Using that Claude account, add your test server to Claude as a custom connector and connect it.
  </Step>

  <Step title="Add the parameter">
    When the browser reaches your authorization endpoint, add `&idp_hint=claude` to the URL and load it again. If the endpoint redirects at once, copy its URL from the browser’s network panel. If you have a **Continue with Claude** page, click its button.
  </Step>

  <Step title="Sign in and approve">
    Sign in with that Claude account. You should see Claude’s approval page. After you approve the request, you should see your sign-up steps, if you have them, and then your permission screen. Check that your privacy policy and terms appeared before the account was created.
  </Step>

  <Step title="Allow access">
    Allow access on your permission screen. You should return to Claude with the connector connected. Then, remove the custom connector.
  </Step>
</Steps>
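
If you repeat the **Add the parameter** step often, a small helper can edit the copied URL for you. This is a sketch with a hypothetical function name. It appends to the query as text so that the existing percent-encoded values stay unchanged.

```python
from urllib.parse import urlsplit


def add_claude_hint(url: str) -> str:
    """Append idp_hint=claude to a copied authorization URL (hypothetical helper)."""
    parts = urlsplit(url)
    # Add a separator only if the URL already has a query.
    prefix = f"{parts.query}&" if parts.query else ""
    return parts._replace(query=f"{prefix}idp_hint=claude").geturl()
```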

If a step doesn’t give the result that it describes, see [Connector troubleshooting](https://platform.claude.com/docs/en/manage-claude/oauth-apps/sign-in-from-your-connector-test#troubleshooting).

The dialog box stays off for your listing until you [test it and ask Anthropic to turn it on](https://platform.claude.com/docs/en/manage-claude/oauth-apps/sign-in-from-your-connector-test).

## If people sign in from your product first

Signing in to your product doesn’t add your connector to Claude. To help your users add it, put a **Connect to Claude** button on the page that follows sign-in, and link it to your listing URL:

```text wrap
https://claude.ai/directory/connectors/SLUG
```

Replace `SLUG` with your listing’s slug. For more about this URL, see [Share an install link](https://claude.com/docs/connectors/building/directory-vs-custom#share-an-install-link).
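
A minimal sketch of that button as a link follows. The function name and the `button` CSS class are hypothetical.

```python
from urllib.parse import quote


def connect_button(slug: str) -> str:
    """Return a link to your listing URL (hypothetical helper)."""
    # Percent-encode the slug so that it stays one path segment.
    segment = quote(slug, safe="")
    url = f"https://claude.ai/directory/connectors/{segment}"
    # Assumption: your stylesheet defines a "button" class.
    return f'<a class="button" href="{url}">Connect to Claude</a>'
```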

## Next steps

<CardGroup cols={2}>
  <Card title="Test and turn on sign-up from your connector" icon="check" href="https://platform.claude.com/docs/en/manage-claude/oauth-apps/sign-in-from-your-connector-test">
    Test with your listing and ask Anthropic for the dialog box
  </Card>
</CardGroup>