---
title: Set up and publish your sign-in app
url: https://platform.claude.com/docs/en/manage-claude/oauth-apps/sign-in-with-claude-setup
description: Create your OAuth app, test it, and open it to your users.
---

<Warning>
  Signing in with Claude is a Beta Service: prerelease software provided under your agreement with Anthropic, such as the [Commercial Terms of Service](https://www.anthropic.com/legal/commercial-terms), and the [Service Specific Terms](https://www.anthropic.com/legal/service-specific-terms). Endpoints, parameters, and behavior can change during the beta. It might not be suitable for production use.
</Warning>

To support [signing in with Claude](https://platform.claude.com/docs/en/manage-claude/oauth-apps/sign-in-with-claude), create an OAuth app in the Claude Console (Steps 1–3), and then [write the sign-in code](https://platform.claude.com/docs/en/manage-claude/oauth-apps/sign-in-with-claude-setup#write-the-code) that uses it (Step 4). After that, test it (Step 5) and publish it (Step 6).

## Before you begin

You create the app in a [Claude Console](https://platform.claude.com/) organization, not in a claude.ai organization. The organization must be on the first-party Claude API (`api.anthropic.com`). If you use Claude only through a cloud platform, create a separate organization on the Claude API for the app.

You also need the following:

* The Admin role in that organization.
* For an app with a back end, a way to [authenticate as your app](https://platform.claude.com/docs/en/manage-claude/oauth-apps/endpoints-and-parameters#client-authentication): either a client secret that you create in the Console or a signed JWT. The JWT comes from an [identity provider](https://platform.claude.com/docs/en/manage-claude/oauth-apps/sign-in-with-claude-setup#set-up-client-authentication) such as AWS, Google Cloud, or Kubernetes.

## Step 1: Choose a client type

The type depends on whether your app has a back end, a server that you run:

* **Your app has a back end:** Choose a confidential client. Your back end authenticates your app with a signed JWT, called a client assertion (`private_key_jwt`), or with a client secret. You set it up in Step 3. Only this type can add Linked billing.
* **Your app runs only in a browser:** Add a back end and choose a confidential client, even though the Console lists browsers under **Public client**. The token endpoint doesn’t support CORS.
* **Your desktop, mobile, or CLI app has no back end:** Choose a public client. It sends no credential, so it skips Step 3. See [Public clients](https://platform.claude.com/docs/en/manage-claude/oauth-apps/sign-in-with-claude-scopes-tokens-and-claims#public-clients).
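
The three cases above can be written as one decision. This is a minimal sketch: `ClientChoice`, `choose_client`, and the platform labels are hypothetical names for illustration, not part of any Anthropic API.

```python
from dataclasses import dataclass


@dataclass(frozen=True)
class ClientChoice:
    """Hypothetical record of the Step 1 decision."""

    client_type: str  # "confidential" or "public"
    must_add_back_end: bool
    skips_step_3: bool


def choose_client(platform: str, has_back_end: bool) -> ClientChoice:
    """Map an app's shape to a client type. The platform labels are hypothetical."""
    if has_back_end:
        # Any app with a back end is a confidential client.
        return ClientChoice("confidential", False, False)
    if platform == "browser":
        # The token endpoint doesn't support CORS, so a back end is required.
        return ClientChoice("confidential", True, False)
    if platform in {"desktop", "mobile", "cli"}:
        # No credential to send, so client authentication is skipped.
        return ClientChoice("public", False, True)
    raise ValueError(f"unknown platform: {platform}")
```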

## Step 2: Create the app

<Warning>
  Each app receives a different user identifier (`sub`) for the same person, so two apps can lead to two accounts. Keep sign-in on one production app for the life of your integration.
</Warning>
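
The following sketch shows how the duplicate account appears, assuming that your product looks accounts up by `sub`. `AccountStore` and the `sub` values are hypothetical.

```python
class AccountStore:
    """Hypothetical in-memory store that keys accounts by the `sub` claim."""

    def __init__(self) -> None:
        self._accounts: dict[str, int] = {}

    def find_or_create(self, sub: str) -> int:
        # Return the existing account ID, or assign the next ID to a new `sub`.
        return self._accounts.setdefault(sub, len(self._accounts) + 1)


store = AccountStore()
first = store.find_or_create("sub-from-app-a")  # hypothetical value; new account 1
again = store.find_or_create("sub-from-app-a")  # same app, same person: account 1
other = store.find_or_create("sub-from-app-b")  # second app, same person: account 2
```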

To create the app, follow these steps:

<Steps>
  <Step title="Fill in the form">
    Open the [OAuth apps](https://platform.claude.com/customers/oauth-apps) page in the Claude Console and click **Create**. Enter these values:

    * **App name:** The name that your users see when they approve a sign-in.
    * **What the app can do:** Select only **Sign in with Claude for individuals**.
    * **Authentication mode:** The [client type that you chose](https://platform.claude.com/docs/en/manage-claude/oauth-apps/sign-in-with-claude-setup#choose-a-client-type).
    * **Redirect URI:** The address in your product or on your connector’s authorization server that the browser returns to after sign-in. See the [redirect URI rules](https://platform.claude.com/docs/en/manage-claude/oauth-apps/endpoints-and-parameters#redirect-uri-rules).
  </Step>

  <Step title="Accept the terms">
    Select the checkbox to accept the [Linked Identity Terms](https://www.anthropic.com/legal/linked-identity-terms) (the terms for signing in with Claude) on behalf of your organization.
  </Step>

  <Step title="Complete the form">
    The last clicks depend on your client type:

    * **Confidential client:** Click **Continue** and then click **Skip for now**. You set up client authentication in Step 3.
    * **Public client:** Click **Create**.
  </Step>

  <Step title="Copy the client ID">
    The client ID is on the new app’s page. It’s a public value, not a secret.
  </Step>

  <Step title="Add your homepage and logo">
    On the **Appearance** tab, add your app’s homepage and click **Save changes**. Then, upload its logo.
  </Step>

  <Step title="Add any other redirect URI">
    If your product and your connector use different redirect URIs, add the other one on the **Settings** tab and click **Save changes**.
  </Step>
</Steps>

## Step 3: Set up client authentication

A public client skips this step. A confidential client uses one of the following two methods.

### Use a client secret

Click **Create client secret** on the app’s **Client authentication** tab and follow the prompts. Copy the secret because the Console displays it only once. Keep it on your back end and out of your source code.

Send the secret in the request body as `client_secret`, in place of the `client_assertion_type` and `client_assertion` fields. HTTP Basic authentication isn’t supported.
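
A minimal sketch of such a request body follows. It uses JSON encoding and a `client_id` field. The function names and the `OAUTH_CLIENT_SECRET` environment variable are hypothetical.

```python
import json
import os


def load_client_secret() -> str:
    # Hypothetical variable name. Reading it at run time keeps the secret
    # out of your source code.
    return os.environ["OAUTH_CLIENT_SECRET"]


def token_request_body(
    grant_fields: dict[str, str], client_id: str, client_secret: str
) -> bytes:
    """Build a request body that authenticates with a client secret."""
    # The secret replaces the assertion fields, so drop them if present.
    fields = {
        name: value
        for name, value in grant_fields.items()
        if name not in {"client_assertion", "client_assertion_type"}
    }
    fields["client_id"] = client_id
    fields["client_secret"] = client_secret
    # The body is application/json.
    return json.dumps(fields).encode("utf-8")
```

Send the returned bytes as the request body with `content-type: application/json`, and don’t add an `Authorization: Basic` header.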

### Use a signed JWT

Your back end proves that a request to `auth.claude.com` comes from your app by sending a client assertion. A client assertion is a short-lived JWT that your identity provider issues to your back end. To set up client authentication, follow these steps:

<Steps>
  <Step title="Select your identity provider">
    On the app’s **Client authentication** tab, select your **Identity provider**, the issuer that signs your back end’s tokens, such as AWS, Google Cloud, or Kubernetes. To add an issuer, click **Register a new issuer**, fill in the form, and click **Register**. For more about issuers, see [Workload Identity Federation](https://platform.claude.com/docs/en/manage-claude/workload-identity-federation).
  </Step>

  <Step title="Set which tokens match">
    Set a **Subject pattern** that the `sub` claim of your back end’s tokens matches, or set claim conditions under **Advanced match options**. `auth.claude.com` accepts any token from your identity provider that matches the pattern or conditions, so make them as narrow as your back end allows. For the pattern’s syntax, see [Rule matching semantics](https://platform.claude.com/docs/en/manage-claude/wif-reference#rule-matching-semantics).
  </Step>

  <Step title="Save the settings">
    Click **Save**. The tab then displays the **Expected audience**.
  </Step>

  <Step title="Issue client assertions">
    Have your identity provider issue your back end’s client assertions with exactly that audience in their `aud` claim. Keep their lifetime short, because anyone who intercepts a client assertion can use it until it expires. The lifetime must stay within your issuer’s [maximum lifetime](https://platform.claude.com/docs/en/manage-claude/wif-reference#jwt-verification), which is 1 hour by default.
  </Step>
</Steps>

For every claim that a client assertion must contain, see [Client assertion claims](https://platform.claude.com/docs/en/manage-claude/oauth-apps/endpoints-and-parameters#client-assertion-claims).
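
As a local check before you send an assertion, you could inspect its audience and lifetime. In this sketch, the lifetime is `exp` minus `iat`, and `client_assertion_type` takes the standard RFC 7523 value. The function names are hypothetical.

```python
import base64
import json
import time
from typing import Optional

# The standard value from RFC 7523.
ASSERTION_TYPE = "urn:ietf:params:oauth:client-assertion-type:jwt-bearer"


def read_claims(jwt: str) -> dict:
    """Decode the JWT payload. This doesn't verify the signature."""
    payload = jwt.split(".")[1]
    payload += "=" * (-len(payload) % 4)  # restore the base64url padding
    return json.loads(base64.urlsafe_b64decode(payload))


def assertion_problems(
    jwt: str,
    expected_audience: str,
    max_lifetime: int = 3600,  # seconds; the 1-hour default
    now: Optional[float] = None,
) -> list[str]:
    """List the audience and lifetime problems found in a client assertion."""
    claims = read_claims(jwt)
    current = time.time() if now is None else now
    problems = []
    # The aud claim must be exactly the expected audience.
    if claims.get("aud") != expected_audience:
        problems.append("wrong audience")
    # Lifetime is measured as exp minus iat.
    if claims["exp"] - claims["iat"] > max_lifetime:
        problems.append("lifetime too long")
    if claims["exp"] <= current:
        problems.append("expired")
    return problems


def assertion_fields(jwt: str) -> dict[str, str]:
    """Return the two fields that carry the assertion in the request body."""
    return {"client_assertion_type": ASSERTION_TYPE, "client_assertion": jwt}
```

An empty list doesn’t mean that `auth.claude.com` accepts the assertion, because the check skips the signature, the subject pattern, and the other required claims.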

For how each provider issues the token, see the guides in [Identity providers](https://platform.claude.com/docs/en/manage-claude/workload-identity-federation#identity-providers). Another OpenID Connect (OIDC) provider works as a [federation issuer](https://platform.claude.com/docs/en/manage-claude/workload-identity-federation#federation-issuers) if it lets you set the JWT’s audience.

## Step 4: Write the sign-in code

Add the code that sends users to Claude and signs them in:

* **From your app or website:** Follow [How to sign users in](https://platform.claude.com/docs/en/manage-claude/oauth-apps/sign-in-with-claude-flow).
* **From your connector:** Follow [Let people sign up from your connector](https://platform.claude.com/docs/en/manage-claude/oauth-apps/sign-in-from-your-connector), which builds on those steps.

## Step 5: Add test users and test

A new app starts in testing, where only its test users can sign in. The person who created the app is already a test user. To add others, including colleagues, find **Test users** on the app’s **Settings** tab. Enter each person’s Claude account email address and click **Add**. Then, click **Save changes**. For the list’s limits, see [Test user rules](https://platform.claude.com/docs/en/manage-claude/oauth-apps/sign-in-with-claude-setup#test-user-rules).

To test, sign in as a test user. Claude’s approval page should display your app’s name, and the token response should contain an `id_token`.
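
To automate the token response check, a smoke test could look like the following sketch. It assumes that the response is JSON and that the `id_token` is a signed JWT with three dot-separated parts, as in OpenID Connect. `has_id_token` is a hypothetical name.

```python
import json


def has_id_token(response_body: str) -> bool:
    """Report whether a token response contains something shaped like an ID token."""
    # Assumption: the token response is a JSON object.
    token = json.loads(response_body).get("id_token")
    if not isinstance(token, str):
        return False
    # Assumption: header.payload.signature, with no empty part.
    parts = token.split(".")
    return len(parts) == 3 and all(parts)
```

This check covers only the token’s shape. It doesn’t validate the signature or the claims.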

## Step 6: Publish the app for review

After you test sign-in, publish the app so that any Claude user can sign in. For Linked billing, organization-only apps, invoiced billing, or an EU default workspace, first see [Apps that work differently](https://platform.claude.com/docs/en/manage-claude/oauth-apps/sign-in-with-claude-setup#other-ways-to-publish).

### Check the app first

When you publish, the Console can ask you to add a DNS record that proves you control your app’s domain. A DNS change can need up to 48 hours to take effect, so start well before you need the app to be live. To set the homepage and get the record early, use the **Prove your domain** step in the checklist on the app’s page.

Before you publish, check the homepage:

* It’s set in the **Prove your domain** step or on the **Appearance** tab.
* It’s on a domain of your own. A hosting service’s shared domain doesn’t qualify.
* You can change the DNS records of its domain, unless your organization has already proven that domain.

Check these things too:

* The homepage’s hostname is final, and every redirect URI that you need is registered. [Later changes](https://platform.claude.com/docs/en/manage-claude/oauth-apps/sign-in-with-claude-setup#change-a-live-app) can start a review and limit sign-in, and a new redirect URI must then be on a [proven domain](https://platform.claude.com/docs/en/manage-claude/oauth-apps/sign-in-with-claude-setup#domain-rules).
* A confidential client has [client authentication](https://platform.claude.com/docs/en/manage-claude/oauth-apps/sign-in-with-claude-setup#set-up-client-authentication) set up.
* You’re in your organization’s [default workspace](https://platform.claude.com/docs/en/manage-claude/workspaces#how-workspaces-work). The Console can’t send a review from another workspace.

### Send the app for review

To publish the app, follow these steps:

<Steps>
  <Step title="Start the submission">
    Save any unsaved changes on the app’s tabs because the Console doesn’t let you publish until you do. Then, click **Submit for review** on the app’s page.
  </Step>

  <Step title="Prove your domain">
    If the dialog box displays **Prove your domain**, add the TXT record that it gives you where you manage your domain’s DNS. Then, click **Check**. When the domain reads **Proven**, click **Continue**.
  </Step>

  <Step title="Choose whether to include connectors">
    If the dialog box displays **Include your connectors**, see [Submit connectors with the app’s review](https://platform.claude.com/docs/en/manage-claude/oauth-apps/sign-in-from-your-connector-test#include-connectors) before you select any.
  </Step>

  <Step title="Submit the app">
    If the dialog box displays a checkbox to accept terms, select it. Then, click **Submit for review**.
  </Step>
</Steps>

If the domain doesn’t read **Proven**, see the Linked billing section [If you can’t prove the domain](https://platform.claude.com/docs/en/manage-claude/oauth-apps/linked-billing/test-and-publish#if-you-cant-prove-the-domain), which applies to your app too.
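
To see whether the TXT record is visible yet, you could query it yourself. This sketch assumes that the `dig` tool is installed and that you pass the record name and value from the dialog box. The function names are hypothetical.

```python
import re
import subprocess


def parse_txt_records(dig_output: str) -> list[str]:
    """Extract TXT values from `dig +short` output (escaped quotes aren't handled)."""
    records = []
    for line in dig_output.splitlines():
        if line.startswith('"'):  # skip unquoted lines, such as CNAME targets
            # A long value arrives as several quoted chunks, so join them.
            records.append("".join(re.findall(r'"([^"]*)"', line)))
    return records


def txt_record_visible(name: str, expected_value: str) -> bool:
    """Ask the local resolver for the record. Assumes `dig` is on the PATH."""
    result = subprocess.run(
        ["dig", "+short", "TXT", name],
        capture_output=True,
        text=True,
        check=True,
    )
    return expected_value in parse_txt_records(result.stdout)
```

The result reflects only your own resolver, so the Console’s **Check** result might differ while the change spreads.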

The app’s status is then **In review**, unless Anthropic approves it immediately. Your test users can still sign in during the review. Anthropic usually emails the result to the person who published the app. The result is one of these statuses:

* **Active:** Any Claude user can sign in.
* **Not approved:** Only test users can sign in. To ask for another review, contact [Anthropic support](https://support.claude.com/en/articles/9015913-how-to-get-support).

## Change a live app

These changes are saved immediately and send a live app back to review:

* A new name, logo, or homepage
* A new redirect URI, unless the [domain rules](https://platform.claude.com/docs/en/manage-claude/oauth-apps/sign-in-with-claude-setup#domain-rules) exempt it

During the review, people can usually still sign in, but they see your homepage’s hostname in place of the app’s name and logo.

<Warning>
  A new homepage hostname limits sign-in to test users until Anthropic approves it.
</Warning>

Only test users can sign in if any of the following is true:

* You add, remove, or change the homepage’s hostname, including `www.` or another subdomain. Changing it back doesn’t lift the limit.
* The homepage’s hostname contains or imitates `claude` or `anthropic`.
* Anthropic declines the change or hasn’t approved it after 14 days. Another change doesn’t restart the 14 days.
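
Before you edit the homepage, you could test the change against these conditions. This sketch detects only hostnames that contain the two words, not ones that imitate them, and it assumes that the 14 days count from the change that started the review. The function names are hypothetical.

```python
from datetime import date, timedelta
from urllib.parse import urlsplit


def hostname(url: str) -> str:
    # An empty string stands for "no homepage". urlsplit lowercases the hostname.
    return urlsplit(url).hostname or ""


def limits_sign_in(old_homepage: str, new_homepage: str) -> bool:
    """Report whether a homepage edit limits sign-in to test users."""
    old, new = hostname(old_homepage), hostname(new_homepage)
    if old != new:  # added, removed, or changed, including "www."
        return True
    # Covers "contains" only. Imitation of these words isn't detected here.
    return any(word in new for word in ("claude", "anthropic"))


def review_deadline(review_started: date) -> date:
    # Assumption: the count starts with the change that began the review.
    # Later changes don't restart it.
    return review_started + timedelta(days=14)
```

For example, moving from `https://example.com` to `https://www.example.com` changes the hostname, but moving to `https://example.com/home` doesn’t.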

## Limit the app to your organization or open it

An app that is limited to members of your Claude Console organization needs no review. On the **Settings** tab, under **Who can link**, select your organization and save. The status then reads **Active**, but nobody outside your organization can sign in.

<Warning>
  Opening the app to other people later can stop members from signing in until Anthropic approves it.
</Warning>

To open the app, select whichever of these options is available under **Who can link**:

* **Any Claude user:** Available if Anthropic has approved the app. The homepage must be on a proven domain.
* **Test users only:** Available if Anthropic hasn’t approved the app. Add up to 10 members under **Test users** before you save, and then [publish the app](https://platform.claude.com/docs/en/manage-claude/oauth-apps/sign-in-with-claude-setup#publish-the-app).

## Rules and special cases

### Apps that work differently

Publishing and changes work differently in these cases:

| Case | What differs |
| ----- | ----- |
| The app also offers Linked billing | Follow [Test and publish your app](https://platform.claude.com/docs/en/manage-claude/oauth-apps/linked-billing/test-and-publish) for Linked billing. The sign-in rules on this page still apply. |
| Only your organization’s members sign in | The app [needs no review to go live](https://platform.claude.com/docs/en/manage-claude/oauth-apps/sign-in-with-claude-setup#open-an-organization-app), and members can sign in during a change’s review. |
| Anthropic invoices your organization | The app is live as soon as you publish it, and changes need no review. See [If your organization has invoiced billing](https://platform.claude.com/docs/en/manage-claude/oauth-apps/linked-billing/test-and-publish#with-invoiced-billing). |
| Your default workspace is in the EU | The Console can’t send an app or a change for review. Contact [Anthropic support](https://support.claude.com/en/articles/9015913-how-to-get-support). |

### Test user rules

The **Test users** list has these rules:

* It holds up to 10 people.
* An address must match the account’s address exactly, but letter case doesn’t matter. `name+test@example.com` is a different address from `name@example.com`.
* Anyone who isn’t on the list sees a message that the app is in testing. If they return to your app, the app receives `access_denied`.
* After you remove an address, tokens that your app holds for that person might work until they expire.
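
The matching rule and the `access_denied` case can be sketched as follows. The sketch assumes that the error arrives in the standard OAuth 2.0 `error` query parameter of your redirect URI, which this page doesn’t specify. The function names are hypothetical.

```python
from urllib.parse import parse_qs, urlsplit


def is_test_user(address: str, test_users: list[str]) -> bool:
    """Match exactly, ignoring letter case. A "+tag" makes a different address."""
    return address.lower() in {entry.lower() for entry in test_users}


def was_denied(redirect_url: str) -> bool:
    """Report whether the browser came back with access_denied."""
    # Assumption: the standard OAuth 2.0 `error` query parameter.
    query = parse_qs(urlsplit(redirect_url).query)
    return query.get("error") == ["access_denied"]
```

In standard OAuth 2.0, `access_denied` also covers a user who declines the request, so it might not always mean that the person is missing from the list.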

### Domain rules

A domain is a hostname without a leading `www.`, so a homepage at `https://www.example.com` has the domain `example.com`. Your app’s domain is the domain of its homepage. A proven domain covers itself and its subdomains, and it stays proven.

To publish, you prove only the homepage’s domain. A redirect URI can be on another domain, such as an authentication vendor’s. To send a change for review, you need the homepage on a proven domain, unless you only remove the homepage or logo.
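
The domain definitions above can be sketched as two small functions. The names `domain_of` and `is_covered` are hypothetical, and the Console’s own check is the authority.

```python
from urllib.parse import urlsplit


def domain_of(url: str) -> str:
    """Return the URL's hostname without a leading "www."."""
    return (urlsplit(url).hostname or "").removeprefix("www.")


def is_covered(url: str, proven_domains: set[str]) -> bool:
    """Report whether a proven domain covers the URL's hostname."""
    host = urlsplit(url).hostname or ""
    # The leading dot keeps "notexample.com" from matching "example.com".
    return any(
        host == domain or host.endswith("." + domain) for domain in proven_domains
    )
```

Coverage runs downward only: proving `example.com` covers `app.example.com`, but proving `app.example.com` doesn’t cover `example.com`.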

After the app is live, these rules apply to redirect URI changes:

| Change | What must be on a proven domain | Starts a review of a live app |
| ----- | ----- | ----- |
| Add a URI on `localhost`, `127.0.0.1`, or `[::1]` | Nothing | No |
| Add a URI under the same proven domain as the homepage or a registered redirect URI | The new URI and the homepage | No |
| Add a URI on any other domain | The new URI and the homepage | Yes |
| Remove or reorder URIs | Nothing | No |

During a review, any redirect URI change needs the homepage on a proven domain, and each new URI that isn’t local must be on a proven domain too. Registered URIs need no proof.
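
The following sketch is one reading of the table’s three rows about adding a URI, for a live app that isn’t in review. The function names and the returned labels are hypothetical.

```python
from urllib.parse import urlsplit

# urlsplit returns an IPv6 hostname without its brackets.
LOCAL_HOSTS = {"localhost", "127.0.0.1", "::1"}


def covers(domain: str, url: str) -> bool:
    """A proven domain covers itself and its subdomains."""
    host = urlsplit(url).hostname or ""
    return host == domain or host.endswith("." + domain)


def classify_new_uri(
    new_uri: str, homepage: str, registered: list[str], proven: set[str]
) -> str:
    """Return a hypothetical label for the effect of adding a redirect URI."""
    if urlsplit(new_uri).hostname in LOCAL_HOSTS:
        return "no review"  # local URIs need no proof
    covering = [domain for domain in proven if covers(domain, new_uri)]
    homepage_proven = any(covers(domain, homepage) for domain in proven)
    if not covering or not homepage_proven:
        return "needs proof"  # both must be on a proven domain
    # No review if the same proven domain covers the homepage or a registered URI.
    known = [homepage, *registered]
    if any(covers(domain, url) for domain in covering for url in known):
        return "no review"
    return "starts review"
```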