---
title: Sign-in connections
url: https://platform.claude.com/docs/en/manage-claude/oauth-apps/sign-in-with-claude-connections
description: Find a user's link to your app, unlink them, and handle a link that ends.
---

<Warning>
  Signing in with Claude is a Beta Service: prerelease software provided under your agreement with Anthropic, such as the [Commercial Terms of Service](https://www.anthropic.com/legal/commercial-terms), and the [Service Specific Terms](https://www.anthropic.com/legal/service-specific-terms). Endpoints, parameters, and behavior can change during the beta. It might not be suitable for production use.
</Warning>

A sign-in connection is the record of a lasting link between your app and a user’s Claude account. After the user [signs in with Claude](https://platform.claude.com/docs/en/manage-claude/oauth-apps/sign-in-with-claude), it lets your app get new ID tokens without another sign-in. You or the user can end it by unlinking the app.

## When sign-in connections affect you

Sign-in connections matter when you:

* Store refresh tokens for your users
* Help a user who asks whether your app is linked to their account
* Need to end your app’s access for one user, such as after a token leaks
* Get an error from a refresh that worked before

If you need a user’s details only at sign-in, follow [How to sign users in](https://platform.claude.com/docs/en/manage-claude/oauth-apps/sign-in-with-claude-flow) instead. If an organization linked your app for billing, follow [Manage linked customers](https://platform.claude.com/docs/en/manage-claude/oauth-apps/linked-billing/manage-customers).

## How sign-in connections work

When a user signs in and approves [offline access](https://platform.claude.com/docs/en/manage-claude/oauth-apps/sign-in-with-claude-flow#refresh-token), which lets your app keep its access, Anthropic creates a connection. The tokens from that sign-in and from every later refresh belong to that connection. A sign-in without offline access doesn’t create one.

This page covers sign-ins that ask only for [sign-in scopes](https://platform.claude.com/docs/en/manage-claude/oauth-apps/sign-in-with-claude-scopes-tokens-and-claims#scopes). The connection belongs to the user, not to an organization, and each user has at most one sign-in connection with your app. When a user who already has a connection signs in again, the result depends on offline access:

* **With offline access:** The connection keeps its ID and takes the new scopes. The sign-in [ends the earlier tokens](https://platform.claude.com/docs/en/manage-claude/oauth-apps/sign-in-with-claude-scopes-tokens-and-claims#refresh-rules), so store only the user’s newest refresh token.
* **Without offline access:** The connection and its tokens don’t change.
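One way to follow these two rules is to keep a single refresh token for each user and overwrite it only when a new one arrives. This minimal sketch assumes that your app keys storage on the user’s `sub` and that the token response has a `refresh_token` field only when it carries a new refresh token. `RefreshTokenStore` and its methods are hypothetical names, not part of an Anthropic API.

```python
from typing import Optional


class RefreshTokenStore:
    """Hypothetical in-memory store that holds one refresh token for each user."""

    def __init__(self) -> None:
        self._tokens: dict[str, str] = {}

    def record(self, sub: str, token_response: dict) -> None:
        # Assumption: a new refresh token arrives in a "refresh_token" field
        refresh_token = token_response.get("refresh_token")
        if refresh_token:
            # The earlier token has ended, so replace it
            self._tokens[sub] = refresh_token
        # Without a new refresh token, the stored one stays as it is

    def newest(self, sub: str) -> Optional[str]:
        return self._tokens.get(sub)


store = RefreshTokenStore()
store.record("user-sub", {"refresh_token": "first"})   # Offline access approved
store.record("user-sub", {"refresh_token": "second"})  # Later sign-in with offline access
store.record("user-sub", {})                           # Later sign-in without offline access
print(store.newest("user-sub"))  # second
```

A real app would likely back this with encrypted, persistent storage rather than a dictionary.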

## View sign-in connections

With the Admin role, open your app from the [OAuth apps](https://platform.claude.com/customers/oauth-apps) page in the Claude Console. Two tabs show connections:

* **Overview:** The **Linked customers** section lists active connections of every type. A sign-in connection has the type `individual`, and its row doesn’t name the user.
* **User events:** Each sign-in from the last 28 days shows its **Connection ID** if it has one. With the `openid` scope, **Identity** shows the `sub` from the user’s [ID token claims](https://platform.claude.com/docs/en/manage-claude/oauth-apps/sign-in-with-claude-scopes-tokens-and-claims#id-token-claims).

## Unlink a user

<Warning>
  You can’t undo an unlink. To link again, the user has to sign in and approve offline access, which makes a new connection.
</Warning>

Whether you or the user unlinks the app, the user’s tokens behave as follows:

| Token | After the connection ends |
| ----- | ----- |
| The refresh token | Stops working at once |
| The access token | Stops working within a few minutes |
| The ID token | Stays valid until it expires, 10 minutes after issue |

Unlinking doesn’t block the user or change their `sub`. To stop them from signing in again, block that `sub` in your app.
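A block like this lives entirely in your app. The following sketch assumes that your app has already verified the ID token and keeps its own sessions for each `sub`. `AccessGate` and its methods are hypothetical names.

```python
class AccessGate:
    """Hypothetical app-side blocklist and session registry, keyed on sub."""

    def __init__(self) -> None:
        self._blocked: set[str] = set()
        self._sessions: dict[str, set[str]] = {}

    def block(self, sub: str) -> None:
        self._blocked.add(sub)
        # End the sessions that your app already started for this user
        self._sessions.pop(sub, None)

    def start_session(self, claims: dict, session_id: str) -> bool:
        # Assumption: claims come from an ID token that your app has verified
        sub = claims["sub"]
        if sub in self._blocked:
            return False
        self._sessions.setdefault(sub, set()).add(session_id)
        return True

    def is_active(self, sub: str, session_id: str) -> bool:
        return session_id in self._sessions.get(sub, set())


gate = AccessGate()
gate.start_session({"sub": "user-sub"}, "session-1")
gate.block("user-sub")
print(gate.is_active("user-sub", "session-1"))               # False
print(gate.start_session({"sub": "user-sub"}, "session-2"))  # False
```

Checking the `sub` each time a session starts also rejects an ID token that was issued before the unlink and hasn’t expired yet.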

### From your app

Send the user’s newest refresh token as `token` to the revocation endpoint. Include your client ID and client authentication. To supply the client assertion or use another kind of client, see [Before you begin](https://platform.claude.com/docs/en/manage-claude/oauth-apps/sign-in-with-claude-flow#code-snippet-initialization) in How to sign users in.

<CodeGroup exclude="shell:CLI">
  ```bash cURL
  curl https://auth.claude.com/v1/oauth/revoke \
    -H "content-type: application/json" \
    -d @- <<'JSON'
  {
    "token": "YOUR_USERS_REFRESH_TOKEN",
    "client_id": "clid_01ABcDeFgHiJkLmNoPqRsTuV",
    "client_assertion_type": "urn:ietf:params:oauth:client-assertion-type:jwt-bearer",
    "client_assertion": "YOUR_CLIENT_ASSERTION_JWT"
  }
  JSON
  ```

  <CodeGroupItem language="CLI">
    The `ant` CLI has no command for `auth.claude.com`. Send the request with cURL or in your application’s language.
  </CodeGroupItem>

  ```python Python
  # Needs httpx
  import os
  from pathlib import Path

  import httpx

  assertion_file = Path(os.environ["CLIENT_ASSERTION_FILE"])

  response = httpx.post(
      "https://auth.claude.com/v1/oauth/revoke",
      json={
          "token": os.environ["USER_REFRESH_TOKEN"],
          "client_id": "clid_01ABcDeFgHiJkLmNoPqRsTuV",
          "client_assertion_type": "urn:ietf:params:oauth:client-assertion-type:jwt-bearer",
          "client_assertion": assertion_file.read_text().strip(),
      },
      timeout=10,
  )
  if not response.is_success:
      # Report the error code only, to keep the response body out of logs
      try:
          error = response.json().get("error")
      except ValueError:
          error = None
      code = error if isinstance(error, str) else ""
      raise RuntimeError(f"Revoke failed: {response.status_code} {code}")

  print(response.json()["revoked_connection_ids"])
  ```

  ```typescript TypeScript
  import { readFile } from "node:fs/promises";

  const jwt = await readFile(process.env.CLIENT_ASSERTION_FILE!, "utf8");

  const response = await fetch("https://auth.claude.com/v1/oauth/revoke", {
    method: "POST",
    redirect: "error",
    signal: AbortSignal.timeout(10_000),
    headers: { "content-type": "application/json" },
    body: JSON.stringify({
      token: process.env.USER_REFRESH_TOKEN,
      client_id: "clid_01ABcDeFgHiJkLmNoPqRsTuV",
      client_assertion_type: "urn:ietf:params:oauth:client-assertion-type:jwt-bearer",
      client_assertion: jwt.trim()
    })
  });
  if (!response.ok) {
    // Report the error code only, to keep the response body out of logs
    const { error }: { error?: unknown } = await response
      .text()
      .then((body) => JSON.parse(body))
      .catch(() => ({}));
    const code = typeof error === "string" ? error : "";
    throw new Error(`Revoke failed: ${response.status} ${code}`);
  }

  const result: { revoked_connection_ids: string[] } = JSON.parse(await response.text());
  console.log(result.revoked_connection_ids);
  ```

  ```csharp C#
  using System.Net.Http.Json;
  using System.Text.Json;

  var assertionFile = Environment.GetEnvironmentVariable("CLIENT_ASSERTION_FILE")!;
  var jwt = await File.ReadAllTextAsync(assertionFile);

  // Never send the client assertion on to another address
  using var http = new HttpClient(new HttpClientHandler { AllowAutoRedirect = false })
  {
      Timeout = TimeSpan.FromSeconds(10),
  };
  using var response = await http.PostAsJsonAsync(
      "https://auth.claude.com/v1/oauth/revoke",
      new Dictionary<string, string>
      {
          ["token"] = Environment.GetEnvironmentVariable("USER_REFRESH_TOKEN")!,
          ["client_id"] = "clid_01ABcDeFgHiJkLmNoPqRsTuV",
          ["client_assertion_type"] = "urn:ietf:params:oauth:client-assertion-type:jwt-bearer",
          ["client_assertion"] = jwt.Trim(),
      }
  );
  if (!response.IsSuccessStatusCode)
  {
      // Report the error code only, to keep the response body out of logs
      string? code = null;
      try
      {
          code = (await response.Content.ReadFromJsonAsync<Refusal>())?.Error;
      }
      catch (JsonException) { }
      throw new HttpRequestException($"Revoke failed: {(int)response.StatusCode} {code}");
  }

  var result = await response.Content.ReadFromJsonAsync<JsonElement>();
  Console.WriteLine(result.GetProperty("revoked_connection_ids"));

  record Refusal(string? Error);
  ```

  ```go Go
  package main

  import (
  	"bytes"
  	"encoding/json"
  	"fmt"
  	"log"
  	"net/http"
  	"os"
  	"strings"
  	"time"
  )

  func main() {
  	jwt, err := os.ReadFile(os.Getenv("CLIENT_ASSERTION_FILE"))
  	if err != nil {
  		log.Fatal(err)
  	}

  	body, err := json.Marshal(map[string]string{
  		"token":                 os.Getenv("USER_REFRESH_TOKEN"),
  		"client_id":             "clid_01ABcDeFgHiJkLmNoPqRsTuV",
  		"client_assertion_type": "urn:ietf:params:oauth:client-assertion-type:jwt-bearer",
  		"client_assertion":      strings.TrimSpace(string(jwt)),
  	})
  	if err != nil {
  		log.Fatal(err)
  	}

  	httpClient := &http.Client{
  		Timeout: 10 * time.Second,
  		// Never send the client assertion on to another address
  		CheckRedirect: func(*http.Request, []*http.Request) error {
  			return http.ErrUseLastResponse
  		},
  	}
  	endpoint := "https://auth.claude.com/v1/oauth/revoke"
  	response, err := httpClient.Post(endpoint, "application/json", bytes.NewReader(body))
  	if err != nil {
  		log.Fatal(err)
  	}
  	defer response.Body.Close()
  	if response.StatusCode/100 != 2 {
  		// Report the error code only, to keep the response body out of logs
  		var refusal struct{ Error string }
  		_ = json.NewDecoder(response.Body).Decode(&refusal)
  		log.Fatalf("revoke failed: %d %s", response.StatusCode, refusal.Error)
  	}

  	var result struct {
  		RevokedConnectionIDs []string `json:"revoked_connection_ids"`
  	}
  	if err := json.NewDecoder(response.Body).Decode(&result); err != nil {
  		log.Fatal(err)
  	}
  	fmt.Println(result.RevokedConnectionIDs)
  }
  ```

  ```java Java
  // Needs Java 25 or later
  import module java.base;
  import module java.net.http;
  import com.fasterxml.jackson.databind.ObjectMapper; // Needs Jackson

  void main() throws Exception {
      var jwt = Files.readString(Path.of(System.getenv("CLIENT_ASSERTION_FILE")));

      var mapper = new ObjectMapper();
      var body = mapper.createObjectNode()
          .put("token", System.getenv("USER_REFRESH_TOKEN"))
          .put("client_id", "clid_01ABcDeFgHiJkLmNoPqRsTuV")
          .put("client_assertion_type", "urn:ietf:params:oauth:client-assertion-type:jwt-bearer")
          .put("client_assertion", jwt.strip());

      var request = HttpRequest.newBuilder(URI.create("https://auth.claude.com/v1/oauth/revoke"))
          .header("content-type", "application/json")
          .timeout(Duration.ofSeconds(10))
          .POST(HttpRequest.BodyPublishers.ofString(body.toString()))
          .build();
      var response = HttpClient.newHttpClient().send(request, HttpResponse.BodyHandlers.ofString());
      if (response.statusCode() / 100 != 2) {
          // Report the error code only, to keep the response body out of logs
          String code;
          try {
              code = mapper.readTree(response.body()).path("error").asText();
          } catch (IOException notJson) {
              code = "";
          }
          throw new IOException("Revoke failed: " + response.statusCode() + " " + code);
      }

      IO.println(mapper.readTree(response.body()).get("revoked_connection_ids"));
  }
  ```

  ```php PHP
  <?php
  // Needs PHP 8.4 or later for http_get_last_response_headers()

  $jwt = file_get_contents((string) getenv('CLIENT_ASSERTION_FILE'))
      ?: throw new \RuntimeException("Can't read the client assertion file");

  $body = json_encode([
      'token' => getenv('USER_REFRESH_TOKEN'),
      'client_id' => 'clid_01ABcDeFgHiJkLmNoPqRsTuV',
      'client_assertion_type' => 'urn:ietf:params:oauth:client-assertion-type:jwt-bearer',
      'client_assertion' => trim($jwt),
  ], JSON_THROW_ON_ERROR);

  $context = stream_context_create(['http' => [
      'method' => 'POST',
      'header' => 'content-type: application/json',
      'content' => $body,
      'timeout' => 10,
      'follow_location' => 0, // never send the client assertion on to another address
      'ignore_errors' => true, // keep the body of an error response
  ]]);
  $response = file_get_contents('https://auth.claude.com/v1/oauth/revoke', context: $context);
  $status = http_get_last_response_headers()[0] ?? '';
  if ($response === false || !preg_match('{^HTTP/\S+ 2}', $status)) {
      // Report the error code only, to keep the response body out of logs
      $refusal = json_decode((string) $response, associative: true);
      $error = is_array($refusal) ? ($refusal['error'] ?? null) : null;
      $code = is_string($error) ? $error : '';
      throw new \RuntimeException("Revoke failed: {$status} {$code}");
  }

  /** @var array{revoked_connection_ids: list<string>} $result */
  $result = json_decode($response, associative: true, flags: JSON_THROW_ON_ERROR);
  echo json_encode($result['revoked_connection_ids']), PHP_EOL;
  ```

  ```ruby Ruby
  require "json"
  require "net/http"

  jwt = File.read(ENV.fetch("CLIENT_ASSERTION_FILE"))

  body = {
    token: ENV.fetch("USER_REFRESH_TOKEN"),
    client_id: "clid_01ABcDeFgHiJkLmNoPqRsTuV",
    client_assertion_type: "urn:ietf:params:oauth:client-assertion-type:jwt-bearer",
    client_assertion: jwt.strip
  }
  response = Net::HTTP.start("auth.claude.com", 443, use_ssl: true, read_timeout: 10) do |http|
    http.post("/v1/oauth/revoke", body.to_json, "content-type" => "application/json")
  end
  unless response.is_a?(Net::HTTPSuccess)
    # Report the error code only, to keep the response body out of logs
    error = begin
      JSON.parse(response.body)["error"]
    rescue JSON::ParserError, TypeError
      nil
    end
    raise "Revoke failed: #{response.code} #{error if error.is_a?(String)}"
  end

  puts(JSON.parse(response.body).fetch("revoked_connection_ids").to_json)
  ```

  ```rust Rust
  // cargo add anyhow serde_json
  // cargo add reqwest --features json
  // cargo add tokio --features full
  use std::{env, time::Duration};

  use anyhow::bail;
  use serde_json::{Value, json};
  use tokio::fs;

  #[tokio::main]
  async fn main() -> anyhow::Result<()> {
      let assertion = fs::read_to_string(env::var("CLIENT_ASSERTION_FILE")?).await?;

      let request = json!({
          "token": env::var("USER_REFRESH_TOKEN")?,
          "client_id": "clid_01ABcDeFgHiJkLmNoPqRsTuV",
          "client_assertion_type": "urn:ietf:params:oauth:client-assertion-type:jwt-bearer",
          "client_assertion": assertion.trim(),
      });
      // Never send the client assertion on to another address
      let http = reqwest::Client::builder()
          .redirect(reqwest::redirect::Policy::none())
          .build()?;
      let response = http
          .post("https://auth.claude.com/v1/oauth/revoke")
          .json(&request)
          .timeout(Duration::from_secs(10))
          .send()
          .await?;
      let status = response.status();
      if !status.is_success() {
          // Report the error code only, to keep the response body out of logs
          let refusal: Value = response.json().await.unwrap_or_default();
          let code = refusal["error"].as_str().unwrap_or_default();
          bail!("Revoke failed: {status} {code}");
      }

      let body: Value = response.json().await?;
      println!("{}", body["revoked_connection_ids"]);
      Ok(())
  }
  ```
</CodeGroup>

The response lists the connection that ended:

```json
{
  "revoked_connection_ids": ["ocon_01HV9Z"]
}
```

An empty list means that the request unlinked nothing. The connection might have already ended, or the token might not meet the [sign-in revocation rules](https://platform.claude.com/docs/en/manage-claude/oauth-apps/sign-in-with-claude-scopes-tokens-and-claims#revocation). If the link might still be active, [unlink in the Console](https://platform.claude.com/docs/en/manage-claude/oauth-apps/sign-in-with-claude-connections#unlink-in-the-console) or have the user [unlink on claude.ai](https://platform.claude.com/docs/en/manage-claude/oauth-apps/sign-in-with-claude-connections#unlink-on-claude-ai).
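Because a successful response can still unlink nothing, check the list and not only the status code. This minimal sketch assumes that you have already parsed the response body. The `finish_unlink` function and the `tokens` and `follow_ups` collections are hypothetical stand-ins for your app’s own storage.

```python
def finish_unlink(sub: str, result: dict, tokens: dict, follow_ups: set) -> bool:
    """Hypothetical helper. Return True if the revoke request ended a connection."""
    if result["revoked_connection_ids"]:
        # The refresh token no longer works, so stop storing it
        tokens.pop(sub, None)
        return True
    # Nothing was unlinked and the link might still be active, so flag it for review
    follow_ups.add(sub)
    return False


tokens = {"sub-a": "refresh-a", "sub-b": "refresh-b"}
follow_ups: set[str] = set()
print(finish_unlink("sub-a", {"revoked_connection_ids": ["ocon_01HV9Z"]}, tokens, follow_ups))  # True
print(finish_unlink("sub-b", {"revoked_connection_ids": []}, tokens, follow_ups))  # False
```

Each flagged user can then be unlinked in the Console or asked to unlink on claude.ai.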

### In the Console

To unlink a user by connection ID, follow these steps:

1. On the **User events** tab, find the user’s `sub` and copy their most recent **Connection ID**.
2. On the **Overview** tab, find the row with that ID.
3. Select **Unlink** from the row’s menu and confirm.

If you can’t find the ID, ask the user to unlink on claude.ai.

### On claude.ai

Users unlink your app in **Settings > Account** under **External apps you signed in to with Claude**.

## Handle an ended sign-in connection

Anthropic doesn’t notify your app when a connection ends. When a refresh fails with `invalid_grant`, treat the user as signed out and send them to sign in again with offline access. If your app keeps tokens on each device, let the user start that sign-in, because it ends their tokens on other devices.

The error can mean that the user unlinked your app or clicked **Log out of all devices** on claude.ai. An expired or replaced refresh token gets the same error. For other refresh errors, see [Sign-in errors](https://platform.claude.com/docs/en/manage-claude/oauth-apps/sign-in-with-claude-scopes-tokens-and-claims#errors).
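The decision after a failed refresh might look like the following sketch. It assumes that the error response is a JSON object with the code in an `error` field. `NextStep`, `handle_refresh_error`, and the `tokens` dictionary are hypothetical names for your app’s own logic and storage.

```python
from enum import Enum


class NextStep(Enum):
    """Hypothetical outcomes for your app to act on."""

    START_SIGN_IN = "start_sign_in"  # Send the user to sign in with offline access
    OFFER_SIGN_IN = "offer_sign_in"  # Show a sign-in button and wait for the user
    OTHER_ERROR = "other_error"      # Look up the code in the sign-in errors


def handle_refresh_error(
    sub: str, sent_token: str, error_body: dict, tokens: dict, *, per_device: bool
) -> NextStep:
    # Assumption: the error code is in an "error" field
    if error_body.get("error") != "invalid_grant":
        return NextStep.OTHER_ERROR
    # Drop only the token that failed, in case a newer one was stored meanwhile
    if tokens.get(sub) == sent_token:
        del tokens[sub]
    # A new sign-in ends tokens on other devices, so let the user choose to start it
    return NextStep.OFFER_SIGN_IN if per_device else NextStep.START_SIGN_IN


tokens = {"user-sub": "ended-token"}
step = handle_refresh_error(
    "user-sub", "ended-token", {"error": "invalid_grant"}, tokens, per_device=True
)
print(step.value)  # offer_sign_in
```

The sketch handles every cause of `invalid_grant` the same way, because the error code alone doesn’t tell them apart.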

## Reference

<CardGroup cols={2}>
  <Card title="Sign-in scopes, tokens, and claims" icon="book" href="https://platform.claude.com/docs/en/manage-claude/oauth-apps/sign-in-with-claude-scopes-tokens-and-claims">
    Refresh rules, revocation, and sign-in errors
  </Card>

  <Card title="OAuth endpoints and parameters" icon="book" href="https://platform.claude.com/docs/en/manage-claude/oauth-apps/endpoints-and-parameters">
    Token lifetimes, client authentication, and revocation errors
  </Card>
</CardGroup>