---
title: Sign-in scopes, tokens, and claims
url: https://platform.claude.com/docs/en/manage-claude/oauth-apps/sign-in-with-claude-scopes-tokens-and-claims
description: Look up the scopes, tokens, claims, and errors for signing in with Claude.
---

<Warning>
  Signing in with Claude is a Beta Service: prerelease software provided under your agreement with Anthropic, such as the [Commercial Terms of Service](https://www.anthropic.com/legal/commercial-terms), and the [Service Specific Terms](https://www.anthropic.com/legal/service-specific-terms). Endpoints, parameters, and behavior can change during the beta. It might not be suitable for production use.
</Warning>

This page lists the values and rules that are specific to [signing in with Claude](https://platform.claude.com/docs/en/manage-claude/oauth-apps/sign-in-with-claude).

[OAuth endpoints and parameters](https://platform.claude.com/docs/en/manage-claude/oauth-apps/endpoints-and-parameters) covers what sign-in shares with [Linked billing](https://platform.claude.com/docs/en/manage-claude/oauth-apps/linked-billing): endpoints, client authentication, token requests, lifetimes, redirect URI rules, and [definitions of terms](https://platform.claude.com/docs/en/manage-claude/oauth-apps/endpoints-and-parameters#terms). Where the two pages differ, follow this page for sign-in requests.

## Discovery document

The discovery document is at `https://identity.anthropic.com/users/.well-known/openid-configuration`. Fetch the signing keys from its `jwks_uri` rather than hardcoding them. If the document doesn’t list an endpoint that you need, use the [endpoint URLs](https://platform.claude.com/docs/en/manage-claude/oauth-apps/endpoints-and-parameters#endpoints) in OAuth endpoints and parameters.
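
The following minimal sketch shows one way to read the signing keys through `jwks_uri`. The function names are hypothetical, and the sketch assumes the key set uses the standard JWK Set shape, with a top-level `keys` array.

```python
import json
from urllib.request import urlopen

DISCOVERY_URL = "https://identity.anthropic.com/users/.well-known/openid-configuration"
ISSUER = "https://identity.anthropic.com/users"


def fetch_json(url):
    """Hypothetical helper: fetch a URL and parse the response body as JSON."""
    with urlopen(url, timeout=10) as response:
        return json.load(response)


def load_signing_keys(fetch=fetch_json):
    """Hypothetical helper: return the keys published at the document's jwks_uri."""
    metadata = fetch(DISCOVERY_URL)
    # Reject a document that names any other issuer.
    if metadata.get("issuer") != ISSUER:
        raise ValueError("unexpected issuer in discovery document")
    # Assumption: the key set is a standard JWK Set with a "keys" array.
    return fetch(metadata["jwks_uri"])["keys"]
```

The sketch doesn’t cache anything. A real app would likely cache the keys instead of fetching them for every sign-in.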

The document includes these values:

| Field | Value |
| ----- | ----- |
| `issuer` | `https://identity.anthropic.com/users` |
| `authorization_endpoint` | `https://auth.claude.com/oauth/authorize` |
| `pushed_authorization_request_endpoint` | `https://auth.claude.com/v1/oauth/par` |
| `token_endpoint` | `https://auth.claude.com/v1/oauth/token` |
| `jwks_uri` | `https://identity.anthropic.com/users/jwks.json` |
| `response_types_supported` | `code` |
| `response_modes_supported` | `query` |
| `grant_types_supported` | `authorization_code`, `refresh_token` |
| `code_challenge_methods_supported` | `S256` |
| `token_endpoint_auth_methods_supported` | `private_key_jwt`, `client_secret_post`, `none` |
| `id_token_signing_alg_values_supported` | `ES256`, `RS256`. Your app uses one: see [Signing algorithm and keys](https://platform.claude.com/docs/en/manage-claude/oauth-apps/sign-in-with-claude-scopes-tokens-and-claims#signing-algorithm-and-keys). |
| `token_endpoint_auth_signing_alg_values_supported` | `ES256`, `ES384`, `ES512`, `ML-DSA-44`, `ML-DSA-65`, `ML-DSA-87`, `PS256`, `PS384`, `PS512`, `RS256`, `RS384`, `RS512` |
| `scopes_supported` | `openid`, `email`, `profile`, `offline_access` |
| `claims_supported` | The claims in [ID token claims](https://platform.claude.com/docs/en/manage-claude/oauth-apps/sign-in-with-claude-scopes-tokens-and-claims#id-token-claims) |
| `subject_types_supported` | `public`, `pairwise`. Your app always receives a [pairwise `sub`](https://platform.claude.com/docs/en/manage-claude/oauth-apps/sign-in-with-claude-scopes-tokens-and-claims#id-token-claims). |
| `authorization_response_iss_parameter_supported` | `true` |
| `request_uri_parameter_supported` | `false` |

`request_uri_parameter_supported` is `false` because `auth.claude.com` doesn’t fetch an authorization request from a URL that you host. A [pushed authorization request](https://platform.claude.com/docs/en/manage-claude/oauth-apps/sign-in-with-claude-flow#pushed-authorization-request) still works: put the `request_uri` that it returns in the authorization URL.
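
As a sketch, the authorization URL after a pushed authorization request can be built like this. The function name is hypothetical, and the sketch assumes the URL carries `client_id` next to `request_uri`, as RFC 9126 describes.

```python
from urllib.parse import urlencode

AUTHORIZATION_ENDPOINT = "https://auth.claude.com/oauth/authorize"


def par_authorization_url(client_id, par_response):
    """Hypothetical helper: build the URL to open after a pushed request."""
    # Assumption (RFC 9126): the URL needs only client_id and request_uri,
    # because the other parameters were already sent to the PAR endpoint.
    query = urlencode({
        "client_id": client_id,
        "request_uri": par_response["request_uri"],
    })
    return f"{AUTHORIZATION_ENDPOINT}?{query}"
```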

## Public clients

A [public client](https://platform.claude.com/docs/en/manage-claude/oauth-apps/sign-in-with-claude-setup#choose-a-client-type) sends no client assertion. Of the [client authentication](https://platform.claude.com/docs/en/manage-claude/oauth-apps/endpoints-and-parameters#client-authentication) parameters, it sends only `client_id`. It can use a standard or a pushed authorization request.
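
This minimal sketch builds a code exchange for a public client, with `client_id` as its only client authentication parameter. The function name is hypothetical. The request body is JSON and includes the `code`, `redirect_uri`, and `code_verifier` parameters.

```python
import json
from urllib.request import Request

TOKEN_ENDPOINT = "https://auth.claude.com/v1/oauth/token"


def public_code_exchange_request(client_id, code, redirect_uri, code_verifier):
    """Hypothetical helper: build, but don't send, a public client's token request."""
    body = json.dumps({
        "grant_type": "authorization_code",
        "code": code,
        "redirect_uri": redirect_uri,
        "code_verifier": code_verifier,
        "client_id": client_id,  # No client assertion or secret is included.
    }).encode("utf-8")
    return Request(
        TOKEN_ENDPOINT,
        data=body,
        headers={"Content-Type": "application/json"},
        method="POST",
    )
```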

## Local redirect URIs

A desktop or CLI app of either client type can receive the callback on `localhost`, `127.0.0.1`, or `[::1]`. To accept any port, register an asterisk as the port, such as `http://localhost:*/callback`. Then, send the real port in `redirect_uri`. See [Redirect URI rules](https://platform.claude.com/docs/en/manage-claude/oauth-apps/endpoints-and-parameters#redirect-uri-rules).
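
The following sketch lets the operating system pick a free port and puts that port in `redirect_uri`. It assumes you registered `http://127.0.0.1:*/callback`. The class and function names are hypothetical.

```python
from http.server import BaseHTTPRequestHandler, HTTPServer
from urllib.parse import parse_qs, urlsplit


class CallbackHandler(BaseHTTPRequestHandler):
    """Hypothetical handler that records the callback's query parameters."""

    def do_GET(self):
        url = urlsplit(self.path)
        if url.path != "/callback":
            self.send_error(404)
            return
        self.server.callback_params = parse_qs(url.query)
        self.send_response(200)
        self.send_header("Content-Type", "text/plain; charset=utf-8")
        self.end_headers()
        self.wfile.write(b"You can close this window.")

    def log_message(self, format, *args):
        # Skip logging: the request line contains the authorization code.
        pass


def start_callback_server():
    """Listen on a free loopback port and return the server and redirect URI."""
    # Assumption: http://127.0.0.1:*/callback is a registered redirect URI.
    server = HTTPServer(("127.0.0.1", 0), CallbackHandler)  # Port 0 picks a free port.
    server.callback_params = None
    port = server.server_address[1]
    return server, f"http://127.0.0.1:{port}/callback"


def wait_for_callback(server):
    """Serve requests until /callback is hit, then close the server."""
    try:
        while server.callback_params is None:
            server.handle_request()
        return server.callback_params
    finally:
        server.server_close()
```

Start the server before you open the browser so that the port is known when you build the authorization request.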

## Authorization request parameters

Send the [authorization request parameters](https://platform.claude.com/docs/en/manage-claude/oauth-apps/endpoints-and-parameters#authorization-request-parameters) either in the query string of a standard authorization request or in the body of a pushed authorization request. These parameters differ for sign-in:

| Parameter | Required | Description |
| ----- | ----- | ----- |
| `scope` | Required | One or more [sign-in scopes](https://platform.claude.com/docs/en/manage-claude/oauth-apps/sign-in-with-claude-scopes-tokens-and-claims#scopes), for example, `openid email`. Include `openid` to get an ID token. |
| `nonce` | Recommended | A random value, up to 512 characters, that `auth.claude.com` returns in the ID token. If you send one, check it. |
| `request_uri` | Only after a pushed authorization request | The value that the pushed authorization request (PAR) endpoint returned |

Leave out `connection_type`, `connection_auth_target`, and `user_profile_id`: sign-in doesn’t use them.
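
A minimal sketch of a standard authorization request for sign-in follows. The function names are hypothetical. The `response_type`, `state`, `code_challenge`, and `code_challenge_method` parameter names are assumptions taken from OAuth 2.0 and PKCE, with the `code` and `S256` values from the discovery document.

```python
import base64
import hashlib
import secrets
from urllib.parse import quote, urlencode

AUTHORIZATION_ENDPOINT = "https://auth.claude.com/oauth/authorize"


def s256_challenge(verifier):
    """Return the PKCE S256 challenge: unpadded base64url of SHA-256(verifier)."""
    digest = hashlib.sha256(verifier.encode("ascii")).digest()
    return base64.urlsafe_b64encode(digest).rstrip(b"=").decode("ascii")


def start_sign_in(client_id, redirect_uri, scopes=("openid", "email")):
    """Hypothetical helper: return the URL to open and the values to keep."""
    pending = {
        "state": secrets.token_urlsafe(32),          # Compare with the callback.
        "nonce": secrets.token_urlsafe(32),          # Compare with the ID token.
        "code_verifier": secrets.token_urlsafe(32),  # Send in the code exchange.
    }
    # Assumption: standard OAuth 2.0 and PKCE parameter names.
    query = urlencode(
        {
            "response_type": "code",
            "client_id": client_id,
            "redirect_uri": redirect_uri,
            "scope": " ".join(scopes),
            "state": pending["state"],
            "nonce": pending["nonce"],
            "code_challenge": s256_challenge(pending["code_verifier"]),
            "code_challenge_method": "S256",
        },
        quote_via=quote,  # Encode the spaces in scope as %20.
    )
    return f"{AUTHORIZATION_ENDPOINT}?{query}", pending
```

Each random value is 43 characters long, well under the 512-character limit for `nonce`.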

The `prompt=login` and `max_age` parameters don’t make the person sign in to Claude again. To learn when they last signed in, read the `auth_time` claim.
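
If your app cares how recent that sign-in is, it can compare `auth_time` with its own limit, as in this sketch. The function name and the limit are hypothetical, and the sketch assumes `auth_time` is in seconds since the Unix epoch, as in OpenID Connect Core.

```python
import time


def signed_in_recently(claims, limit_seconds, now=None):
    """Hypothetical helper: is auth_time within limit_seconds of now?"""
    auth_time = claims.get("auth_time")
    if auth_time is None:
        # ID tokens from a refresh have no auth_time.
        return False
    now = time.time() if now is None else now
    # Assumption: auth_time is in seconds since the Unix epoch.
    return now - auth_time <= limit_seconds
```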

## Scopes

Both client types can request these scopes. An app that you create for sign-in starts with `openid`, `email`, and `profile` turned on. For Linked billing, see the [billing scopes](https://platform.claude.com/docs/en/manage-claude/oauth-apps/endpoints-and-parameters#scopes) in OAuth endpoints and parameters.

| Scope | Description |
| ----- | ----- |
| `openid` | An ID token identifying the person who signed in |
| `email` | The person’s email address in the ID token. Needs `openid`. |
| `profile` | The person’s name in the ID token. Needs `openid`. |
| `offline_access` | A refresh token that covers the other requested scopes. Before you request this scope, turn on **Offline access** on the app’s **Permissions** tab. |

A request that has only these scopes and no `connection_type` doesn’t need an organization, so the approval page doesn’t ask the person to select one. All other requests, such as those for Linked billing, need one of the person’s Claude organizations. The app’s **Who can link** setting can still limit sign-in to members of your organization.
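
These scope rules can be sketched as two local checks. The function names are hypothetical, and the sketch only restates the rules in this section. It doesn’t know which scopes are turned on for your app.

```python
SIGN_IN_SCOPES = {"openid", "email", "profile", "offline_access"}


def check_scope(scope):
    """Hypothetical helper: reject email or profile without openid."""
    scopes = set(scope.split())
    if scopes & {"email", "profile"} and "openid" not in scopes:
        raise ValueError("email and profile need openid")
    return scopes


def needs_organization(scope, connection_type=None):
    """Hypothetical helper: does the request need a Claude organization?"""
    # Only sign-in scopes and no connection_type means no organization.
    only_sign_in = set(scope.split()) <= SIGN_IN_SCOPES
    return connection_type is not None or not only_sign_in
```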

## Token response

The response to a [token request](https://platform.claude.com/docs/en/manage-claude/oauth-apps/endpoints-and-parameters#token-request-and-response) contains these fields:

| Response field | Value |
| ----- | ----- |
| `access_token` | An access token that expires after 1 hour. Sign-in doesn’t use it: the ID token carries the person’s details. |
| `token_type` | `Bearer` |
| `expires_in` | `3600` |
| `scope` | The granted scopes |
| `id_token` | The only field that identifies the person. Returned only when `scope` includes `openid`. See [ID token claims](https://platform.claude.com/docs/en/manage-claude/oauth-apps/sign-in-with-claude-scopes-tokens-and-claims#id-token-claims). |
| `refresh_token` | Returned only when the sign-in included `offline_access` |
| `refresh_token_expires_in` | Seconds until `refresh_token` expires. Absent when there is no `refresh_token`. See the [token lifetimes](https://platform.claude.com/docs/en/manage-claude/oauth-apps/endpoints-and-parameters#lifetimes). |
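
The following sketch reads these fields and treats the refresh token fields as optional. The class and function names are hypothetical, and the sketch assumes `scope` is a space-separated string, as in OAuth 2.0.

```python
import time
from dataclasses import dataclass
from typing import Optional


@dataclass(frozen=True)
class SignInTokens:
    """Hypothetical container for the fields that sign-in uses."""
    id_token: str  # Not yet validated.
    scopes: frozenset
    refresh_token: Optional[str]
    refresh_expires_at: Optional[float]


def parse_token_response(body, now=None):
    """Hypothetical helper: read a parsed JSON token response."""
    if "id_token" not in body:
        raise ValueError("no id_token: the scope must include openid")
    now = time.time() if now is None else now
    lifetime = body.get("refresh_token_expires_in")  # Absent without a refresh token.
    return SignInTokens(
        id_token=body["id_token"],
        scopes=frozenset(body["scope"].split()),  # Assumption: space-separated.
        refresh_token=body.get("refresh_token"),
        refresh_expires_at=None if lifetime is None else now + lifetime,
    )
```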

## Signing algorithm and keys

Your app’s ID tokens use ES256 unless you [switch your app to RS256](https://platform.claude.com/docs/en/manage-claude/oauth-apps/sign-in-with-claude-id-token-signatures#switch-to-rs256) in the Claude Console. The discovery document lists both algorithms. Accept only the one that your app is set to, except during a switch.

A refresh follows the same setting. After a switch takes effect, a refresh returns an ID token with the new algorithm, even for people who signed in earlier.

The key set at `jwks_uri` holds P-256 elliptic curve keys for ES256 and RSA keys for RS256. Each key has a `kid` and an `alg`. The ID token’s header has the `kid` and `alg` of the key that signed it. Use them to [select the key](https://platform.claude.com/docs/en/manage-claude/oauth-apps/sign-in-with-claude-id-token-signatures#verify-the-signature).
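
A minimal sketch of key selection follows. It only picks the key and doesn’t verify the signature, which is a job for a JWT library. The function names and the `allowed_algs` parameter are hypothetical.

```python
import base64
import json


def read_header(id_token):
    """Decode the unverified JWT header, the first dot-separated segment."""
    segment = id_token.split(".")[0]
    padded = segment + "=" * (-len(segment) % 4)  # Restore base64 padding.
    return json.loads(base64.urlsafe_b64decode(padded))


def select_key(id_token, keys, allowed_algs=("ES256",)):
    """Hypothetical helper: return the key whose kid and alg match the header."""
    header = read_header(id_token)
    # Check alg against your app's setting instead of trusting the header.
    if header.get("alg") not in allowed_algs:
        raise ValueError("unexpected signing algorithm")
    for key in keys:
        if key["kid"] == header.get("kid") and key["alg"] == header["alg"]:
            return key
    raise LookupError("no key matches the token's kid and alg")
```

Pass `allowed_algs=("ES256", "RS256")` only during a switch.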

## Refresh rules

Refresh when your app needs a current ID token, for example, to check that the person’s access hasn’t ended. Send the refresh as a [token request](https://platform.claude.com/docs/en/manage-claude/oauth-apps/endpoints-and-parameters#token-request-and-response) with `grant_type` set to `refresh_token` and your `refresh_token`.

These rules replace the refresh rules in OAuth endpoints and parameters and in [Refresh the OAuth tokens](https://platform.claude.com/docs/en/manage-claude/oauth-apps/linked-billing/credential-for-each-customer#refresh-the-tokens), which cover billing connections only.

* **Each refresh replaces the token.** The `refresh_token` in the response replaces the old one, which stops working with no grace period.
* **Send one refresh at a time.** Once a response has replaced a `refresh_token`, don’t send the old one again: that might also end your newest tokens.
* **If you receive no response, a 429, or a 5xx, retry with the same `refresh_token`.** Wait at least as long as any `retry-after` header says. If the earlier request completed, you get `invalid_grant`: sign the person in again.
* **A new sign-in can end the earlier tokens.** This applies if both sign-ins have `offline_access` and only [sign-in scopes](https://platform.claude.com/docs/en/manage-claude/oauth-apps/sign-in-with-claude-scopes-tokens-and-claims#scopes). The person’s earlier refresh token stops working at the code exchange, and their earlier access token stops working within a few minutes, even if those tokens are on another device.
* **A refresh can send a narrower `scope`.** Send only scopes that the person approved. To get every approved scope that’s still on for your app, leave out `scope`, even if an earlier refresh sent a narrower one.
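
The first three rules can be sketched as follows. All names are hypothetical. The sketch assumes that `post` sends the JSON body to the token endpoint with your client authentication, returns `(status, headers, body)` with lowercase header names and a parsed JSON `dict`, and raises `OSError` when no response arrives. It also assumes that `retry-after` is a number of seconds. The backoff and attempt limit are illustrative choices.

```python
import threading
import time


class SignInRequired(Exception):
    """Hypothetical error: the person must sign in again."""


class Refresher:
    """Hypothetical helper that holds one person's newest refresh token."""

    def __init__(self, refresh_token, post, sleep=time.sleep, max_attempts=4):
        self.refresh_token = refresh_token
        self._post = post
        self._sleep = sleep
        self._max_attempts = max_attempts
        self._lock = threading.Lock()

    def refresh(self):
        with self._lock:  # One refresh at a time within this process.
            for attempt in range(self._max_attempts):
                wait = 2 ** attempt  # Illustrative backoff: 1, 2, 4, ... seconds.
                try:
                    status, headers, body = self._post({
                        "grant_type": "refresh_token",
                        "refresh_token": self.refresh_token,
                    })
                except OSError:
                    pass  # No response: retry with the same token.
                else:
                    if status == 200:
                        # The old token has stopped working, so keep the new one.
                        self.refresh_token = body["refresh_token"]
                        return body
                    if status == 429 or status >= 500:
                        # Assumption: retry-after is a number of seconds.
                        wait = max(wait, float(headers.get("retry-after", 0)))
                    elif body.get("error") == "invalid_grant":
                        raise SignInRequired()
                    else:
                        raise RuntimeError(f"refresh failed: {body.get('error')}")
                if attempt + 1 < self._max_attempts:
                    self._sleep(wait)
            raise RuntimeError("refresh did not complete")
```

The lock covers only one process. An app that runs on several servers would need a shared lock and durable storage for the newest token.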

## ID token claims

The ID token is a signed JWT. Before you use its claims, [validate the ID token](https://platform.claude.com/docs/en/manage-claude/oauth-apps/sign-in-with-claude-flow#validate-the-id-token). An [ID token from a refresh](https://platform.claude.com/docs/en/manage-claude/oauth-apps/sign-in-with-claude-scopes-tokens-and-claims#id-tokens-from-a-refresh) has fewer claims than this table lists.

| Claim | Value |
| ----- | ----- |
| `iss` | `https://identity.anthropic.com/users` |
| `sub` | A stable identifier for the person’s Claude account within your OAuth app. It is pairwise: every app, including your own other apps, receives a different `sub` for the same account. |
| `aud` | Your client ID |
| `iat`, `exp` | The issue and expiry times. The ID token expires 10 minutes after issue. |
| `nbf` | The time before which the ID token isn’t valid |
| `jti` | A unique ID for the ID token |
| `auth_time` | The time the person last authenticated to Claude |
| `nonce` | The `nonce` you sent in the authorization request. Absent if you sent none. |
| `email` | The email address on the person’s Claude account. Present only when your authorization request includes the `email` scope. |
| `email_verified` | Either `true` or absent, never `false`. At sign-in, treat an absent claim as unverified. Needs the `email` scope. See [`email_verified` claim](https://platform.claude.com/docs/en/manage-claude/oauth-apps/sign-in-with-claude-scopes-tokens-and-claims#email-verified). |
| `name` | The full name on the person’s Claude account. Present only when your authorization request includes the `profile` scope and the account has a name. |
| `amr` | How the person signed in to Claude, as an array with one value. `otp` means an emailed sign-in link, sign-in code, or organization invite link. `fed` means Google, Apple, Microsoft, or single sign-on. Absent for any other sign-in method. |

Treat `sub` as an opaque, case-sensitive string of up to 255 ASCII characters, and don’t parse it.

The `email` claim can be an Apple relay address on `privaterelay.appleid.com` or `private.icloud.com`. Messages that you send might not reach it, so ask the person for a contact address.
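
The following sketch checks the claims of an ID token whose signature you already verified, then returns `sub`. It isn’t the full validation procedure. The function name and the 60-second clock leeway are hypothetical, and the sketch assumes times are in seconds since the Unix epoch.

```python
import time

ISSUER = "https://identity.anthropic.com/users"


def check_claims(claims, client_id, expected_nonce=None, now=None, leeway=60):
    """Hypothetical helper: check signature-verified claims and return sub."""
    now = time.time() if now is None else now
    if claims.get("iss") != ISSUER:
        raise ValueError("unexpected iss")
    # JWT allows aud to be a string or an array, so accept either form.
    if claims.get("aud") not in (client_id, [client_id]):
        raise ValueError("unexpected aud")
    # Assumption: exp and nbf are in seconds since the Unix epoch.
    if now > claims["exp"] + leeway:
        raise ValueError("token expired")
    if now < claims.get("nbf", 0) - leeway:
        raise ValueError("token not yet valid")
    # Pass expected_nonce=None if you sent no nonce or the token is from a refresh.
    if expected_nonce is not None and claims.get("nonce") != expected_nonce:
        raise ValueError("unexpected nonce")
    return claims["sub"]  # Opaque and case-sensitive: store it unchanged.
```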

### `email_verified` claim

With the `email` scope, a sign-in’s ID token has `email_verified` set to `true` when the person signed in to Claude with one of these:

* **Google:** Google reports the address as verified.
* **Their organization’s single sign-on (SSO):** The address is on one of the organization’s verified domains.
* **An emailed sign-in link or code:** Anthropic sent it to the address, and the person used it to sign in.

### ID tokens from a refresh

A refresh returns an ID token when its scopes include `openid`. That token has the same `sub` but no `nonce`, `auth_time`, `email_verified`, or `amr`. Don’t check `nonce` on it.

If the refresh’s scopes include `email`, the ID token has the account’s current address. Because `email_verified` is always absent after a refresh, its absence doesn’t tell you whether that address is verified. At each sign-in to your app, store the address and whether the ID token includes `email_verified`. After a refresh, compare the stored address with the one in the new ID token:

* **Same address:** Treat it as you did at sign-in.
* **Different address:** Treat the new address as unverified.
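
A minimal sketch of this comparison follows. The names are hypothetical, and the sketch assumes both ID tokens were issued with the `email` scope and that an exact string comparison is enough.

```python
from dataclasses import dataclass


@dataclass(frozen=True)
class StoredEmail:
    """Hypothetical record saved at each sign-in."""
    address: str
    verified: bool


def record_sign_in(claims):
    """Store the address, treating an absent email_verified as unverified."""
    return StoredEmail(claims["email"], claims.get("email_verified") is True)


def verified_after_refresh(stored, claims):
    """Keep the sign-in result for the same address; a new one is unverified."""
    # Assumption: an exact string comparison of the two addresses.
    return stored.verified and claims["email"] == stored.address
```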

## Revocation

In a [revocation request](https://platform.claude.com/docs/en/manage-claude/oauth-apps/endpoints-and-parameters#revocation), identify what to revoke with `token`, because a sign-in has no user profile and its token response has no `connection_id`. A public client sends only `client_id` and `token`.

A sign-in that includes `offline_access` makes a [sign-in connection](https://platform.claude.com/docs/en/manage-claude/oauth-apps/sign-in-with-claude-connections) between the person and your app. To end that connection and all of its access and refresh tokens, send its newest refresh token or the access token that came with it. A token from before the person’s latest sign-in with `offline_access` doesn’t end the connection. For what happens next, see [Handle an ended sign-in connection](https://platform.claude.com/docs/en/manage-claude/oauth-apps/sign-in-with-claude-connections#handle-an-ended-connection).

A sign-in without `offline_access` makes no connection. Sending its access token ends only that token, and `revoked_connection_ids` in the response is empty.
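
This sketch builds the revocation body for a public client from the newest token response. The function names are hypothetical. The sketch builds a JSON body and assumes that a non-empty `revoked_connection_ids` means a connection ended.

```python
import json


def public_revocation_body(client_id, newest_tokens):
    """Hypothetical helper: build the JSON body for a public client."""
    # Use the newest refresh token if there is one. Without offline_access,
    # there is only an access token, and revoking it ends only that token.
    token = newest_tokens.get("refresh_token") or newest_tokens["access_token"]
    return json.dumps({"client_id": client_id, "token": token})


def ended_connection(response):
    """Assumption: a non-empty list means that a connection ended."""
    return bool(response.get("revoked_connection_ids"))
```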

## Errors

The [protocol errors](https://platform.claude.com/docs/en/manage-claude/oauth-apps/endpoints-and-parameters#errors) in OAuth endpoints and parameters apply to sign-in too, except those about billing. These cases differ:

| Error | When | What to do |
| ----- | ----- | ----- |
| `access_denied` on the redirect | The person declined or can’t approve this request. | Explain that the sign-in didn’t complete, and don’t assume that the person declined. Offer another way to sign in to your app. |
| An error page with no redirect | A standard authorization request has a missing or invalid parameter. | Fix the request in your code. |
| An error page with no redirect | A standard authorization request asks for a scope that isn’t allowed for your app. | Turn the scope on from the app’s **Permissions** tab, or don’t request it. |
| `invalid_scope` from the PAR or token endpoint | The requested scope isn’t allowed for your app. | Turn the scope on from the app’s **Permissions** tab, or don’t request it. |
| `invalid_scope` on a refresh | The refresh asked for a scope that the person didn’t approve. | Leave out `scope` or send only approved scopes. |
| `invalid_grant` on a refresh | The refresh token has expired or is no longer valid. | Sign the person in again. |
| `invalid_client` on a refresh | The client assertion failed, or **Offline access** is off on the app’s **Permissions** tab. | If **Offline access** is off, turn it back on. Refresh tokens that were still valid work again. |
| `unauthorized_client` on a code exchange | **Offline access** was turned off after the person approved a request with `offline_access`. | Turn **Offline access** back on. This refusal doesn’t use up the code, so send it again before it expires. |
| `unauthorized_client` on a code exchange | Any other cause. | Contact your Anthropic account team. |
| `unauthorized_client` from the revocation endpoint | A public client sent `connection_id` or `user_profile_id`. | Send `token`. |

Some people can’t approve any sign-in request. For example, a person can’t approve if they belong only to Claude Enterprise organizations and one of those organizations has verified their email domain.
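
Because the same error code can call for different handling at each step, one option is to look up the action by step and error code, as in this sketch. The step names, action names, and fallback are hypothetical. Error pages with no redirect aren’t included, because they don’t return an error code to your app.

```python
# Hypothetical step and action names that restate the table of sign-in errors.
ACTIONS = {
    ("redirect", "access_denied"): "offer_other_sign_in",
    ("par", "invalid_scope"): "check_permissions_tab",
    ("code_exchange", "invalid_scope"): "check_permissions_tab",
    ("code_exchange", "unauthorized_client"): "check_offline_access_or_contact_team",
    # Leaving out scope requests every approved scope that's still on.
    ("refresh", "invalid_scope"): "retry_without_scope",
    ("refresh", "invalid_grant"): "sign_in_again",
    ("refresh", "invalid_client"): "check_assertion_and_offline_access",
    ("revocation", "unauthorized_client"): "send_token_parameter",
}


def action_for(step, error):
    """Return the sign-in action, or fall back to the shared protocol errors."""
    return ACTIONS.get((step, error), "see_protocol_errors")
```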

## Standards

The sign-in flow and the ID token follow [OpenID Connect Core 1.0](https://openid.net/specs/openid-connect-core-1_0.html), and the discovery document follows [OpenID Connect Discovery 1.0](https://openid.net/specs/openid-connect-discovery-1_0.html). These are the known exceptions:

* ID tokens [default to ES256](https://platform.claude.com/docs/en/manage-claude/oauth-apps/sign-in-with-claude-scopes-tokens-and-claims#signing-algorithm-and-keys), but OpenID Connect’s default is RS256. See [Verify ID token signatures](https://platform.claude.com/docs/en/manage-claude/oauth-apps/sign-in-with-claude-id-token-signatures).
* Your app [can’t require a new sign-in](https://platform.claude.com/docs/en/manage-claude/oauth-apps/sign-in-with-claude-scopes-tokens-and-claims#authorization-request-parameters).

[Pushed authorization requests (RFC 9126)](https://www.rfc-editor.org/rfc/rfc9126) are optional. For the other standards, see the [list of standards](https://platform.claude.com/docs/en/manage-claude/oauth-apps/endpoints-and-parameters#standards) in OAuth endpoints and parameters.