---
title: Test and turn on sign-up from your connector
url: https://platform.claude.com/docs/en/manage-claude/oauth-apps/sign-in-from-your-connector-test
description: Test sign-up from your connector, turn it on for your users, and fix common problems.
---

<Warning>
  Signing in with Claude is a Beta Service: prerelease software provided under your agreement with Anthropic, such as the [Commercial Terms of Service](https://www.anthropic.com/legal/commercial-terms), and the [Service Specific Terms](https://www.anthropic.com/legal/service-specific-terms). Endpoints, parameters, and behavior can change during the beta. It might not be suitable for production use.
</Warning>

With [sign-up from your connector](https://platform.claude.com/docs/en/manage-claude/oauth-apps/sign-in-from-your-connector), a dialog box in Claude offers **Continue with Claude** to people who add your connector. The dialog box stays off for your listing until you ask Anthropic to turn it on. On this page, *the app* means the OAuth app that your live server uses, not your test app.

## Before you begin

First, [set up sign-up from your connector](https://platform.claude.com/docs/en/manage-claude/oauth-apps/sign-in-from-your-connector) and check the result on your test server.

To find the connector in the Claude Console and request its review, you need one Claude account with two roles:

* **In the Console organization:** The Admin role.
* **In the claude.ai organization that owns your listing:** A role that manages the listing. On a Team or Enterprise plan, use an Owner or Primary owner. The claude.ai Admin role can’t manage listings, and a custom role might not work.

## Test your connector

Your connector’s test page on claude.ai displays the dialog box each time you click **Connect** or **Test again**. Test there first, because you can’t limit the dialog box to testers after Anthropic turns it on. Testing doesn’t start a review.

For the test itself, you need all of the following:

* A Claude account that can add connectors. If you can, use one on a Free, Pro, Max, or Ultra plan. On a Team or Enterprise plan, the test might be blocked or add the connector for the whole organization.
* No account in your product with that Claude account’s email address, so that the test creates a new account.
* A browser that isn’t logged in to your product.

If **Who can link** on the app’s **Settings** tab reads **Test users only**, do these things before you deploy:

* Add the email address of the Claude account that you test with to the **Test users** list.
* Show the sign-in button only to your test users, for example, by checking a cookie. Otherwise, everyone who visits your login page sees a button that fails for them.
* Make sure that your login page recognizes the browser that you test with as a tester’s browser.
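
The cookie check might look like this minimal sketch. The cookie name, its value, and the `open_to_everyone` flag are hypothetical, so replace them with your own.

```python
from typing import Optional

# Hypothetical cookie name and value. Set this cookie in each tester's browser.
TESTER_COOKIE = "claude_signin_tester"
TESTER_VALUE = "1"


def read_cookie(cookie_header: str, name: str) -> Optional[str]:
    """Return the value of one cookie from a Cookie request header, or None."""
    for pair in cookie_header.split(";"):
        key, _, value = pair.strip().partition("=")
        if key == name:
            return value
    return None


def show_claude_button(cookie_header: str, open_to_everyone: bool = False) -> bool:
    """Decide whether the login page renders the Claude sign-in button."""
    # Hypothetical flag: set it to True when every visitor should see the button.
    if open_to_everyone:
        return True
    return read_cookie(cookie_header, TESTER_COOKIE) == TESTER_VALUE
```

The cookie only hides the button. The **Test users** list still decides who can sign in.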

To run the test, follow these steps:

<Steps>
  <Step title="Deploy your changes">
    Deploy to the authorization server that your listing uses.
  </Step>

  <Step title="Open the test page">
    On the app’s **Settings** tab in the Console, find your connector under **Connectors**. Open the test page as the account that you chose for the test:

    * **The account that you use in the Console:** On the connector’s row, click **Test sign-in**.
    * **Another account:** Select **Copy test link** from the row’s menu, and open the link as that account.
  </Step>

  <Step title="Sign up as a new user">
    On the test page, click **Connect**. In Claude’s dialog box, click **Continue with Claude**, and then complete the connection. You should see the same pages as on your test server.
  </Step>

  <Step title="Sign back in">
    Log out of your product and return to the test page. Click **Test again**, click **Continue with Claude**, and complete the connection. You should reach the same account as before.
  </Step>

  <Step title="Sign in from your login page">
    Log out of your product again and return to the test page. Click **Test again**, and then click **Use a different login**. You should see your login page. Click your Claude sign-in button and complete the connection. You should reach the same account as before.
  </Step>

  <Step title="Clean up">
    Remove the connector from Claude, delete the account that the test created in your product, and log out.
  </Step>
</Steps>

If a step doesn’t give the result that it describes, see [Connector troubleshooting](https://platform.claude.com/docs/en/manage-claude/oauth-apps/sign-in-from-your-connector-test#troubleshooting).
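
The sign-up and sign-in steps check one rule: the first pass creates an account, and every later pass reaches that same account. This minimal sketch shows one way to meet that rule. The `Account` and `AccountStore` classes are hypothetical stand-ins for your user database.

```python
from dataclasses import dataclass
from itertools import count
from typing import Dict, Tuple


@dataclass
class Account:
    """Hypothetical account record in your product."""
    id: int
    email: str


class AccountStore:
    """Hypothetical in-memory stand-in for your user database."""

    def __init__(self) -> None:
        self._by_subject: Dict[str, Account] = {}
        self._ids = count(1)

    def sign_in(self, subject: str, email: str) -> Tuple[Account, bool]:
        """Return the account for this subject and whether this call created it."""
        existing = self._by_subject.get(subject)
        if existing is not None:
            return existing, False
        account = Account(id=next(self._ids), email=email)
        self._by_subject[subject] = account
        return account, True

    def delete(self, subject: str) -> None:
        """Remove the account so that the next sign-in creates a new one."""
        self._by_subject.pop(subject, None)
```

If the dialog box and your login page both call the same lookup, the two paths reach the same account.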

## Turn on the dialog box

Anthropic reviews the connector before it turns on the dialog box. Usually, you request that review when the app is **Active**, is open to any Claude user, and has no other review open. An earlier connector request that’s still in review counts as an open review.

To request the review after you [test the connector](https://platform.claude.com/docs/en/manage-claude/oauth-apps/sign-in-from-your-connector-test#test-your-connector), follow these steps:

<Steps>
  <Step title="Open the app to any Claude user">
    If the app’s status is **Testing**, [publish it for review](https://platform.claude.com/docs/en/manage-claude/oauth-apps/sign-in-with-claude-setup#publish-the-app). If it’s limited to your organization, [open it to other people](https://platform.claude.com/docs/en/manage-claude/oauth-apps/sign-in-with-claude-setup#open-an-organization-app). Continue when its status is **Active** and **Who can link** reads **Any Claude user**.
  </Step>

  <Step title="Show the sign-in button to everyone">
    Remove any check that limits the button to test users. People who sign up through the dialog box need the button to sign in again.
  </Step>

  <Step title="Start the request">
    Switch to your organization’s [default workspace](https://platform.claude.com/docs/en/manage-claude/workspaces#how-workspaces-work) in the Console because a request from another workspace fails. On the app’s **Settings** tab, under **Connectors**, click **Submit for review**.
  </Step>

  <Step title="Select your connectors">
    In the **Submit connectors for review** dialog box, select up to 10 connectors whose servers use this app’s client ID. Then, click **Submit for review**.
  </Step>
</Steps>

Anthropic doesn’t email the result, so check the **Sign-up with Claude** column in the connector’s row:

| Status | What it means |
| ----- | ----- |
| **Test link only** | The dialog box appears only on the test page. |
| **In review** | Anthropic is reviewing the connector. |
| **Live** | The dialog box reaches your users within about 2 hours. As soon as the dialog box appears, [test from your listing](https://platform.claude.com/docs/en/manage-claude/oauth-apps/sign-in-from-your-connector-test#test-from-your-listing). |
| **Not approved** | To find out why, contact [Anthropic support](https://support.claude.com/en/articles/9015913-how-to-get-support). You can request the review again. |

An approved connector reads **Test link only** until Anthropic turns on the dialog box, so don’t submit it again. To find out whether Anthropic approved yours, contact Anthropic support.

To turn off the dialog box, contact Anthropic support. Turning it off also takes about 2 hours.

The Console might let you [submit connectors with the app’s review](https://platform.claude.com/docs/en/manage-claude/oauth-apps/sign-in-from-your-connector-test#include-connectors). Some changes and data settings [block or cancel a request](https://platform.claude.com/docs/en/manage-claude/oauth-apps/sign-in-from-your-connector-test#if-you-cant-request-a-review).

## Test from your listing

Use a Claude account on a Free, Pro, Max, or Ultra plan that has neither your connector nor an account in your product. Use a browser that isn’t logged in to your product.

Add the connector from your listing. In Claude’s dialog box, click **Continue with Claude** and complete the connection. You should see the same pages as on the test page.

If the test fails, ask Anthropic support to turn off the dialog box while you fix the cause.

To find the cause of an unexpected result, see [Connector troubleshooting](https://platform.claude.com/docs/en/manage-claude/oauth-apps/sign-in-from-your-connector-test#troubleshooting). To repeat the test as a new user, remove the connector from Claude, delete the test account in your product, and log out.

## Troubleshooting

For errors that `auth.claude.com` returns, see [Sign-in errors](https://platform.claude.com/docs/en/manage-claude/oauth-apps/sign-in-with-claude-scopes-tokens-and-claims#errors).

### No dialog box appears

First, check that Anthropic has [turned on the dialog box](https://platform.claude.com/docs/en/manage-claude/oauth-apps/sign-in-from-your-connector-test#turn-on-the-dialog-box). If it did so less than 2 hours ago, wait and try again.

Even when the dialog box is on, Claude doesn’t display it in cases such as the following. Some depend on the person’s account:

* The person already has the connector and has completed sign-in to your product. To see the dialog box again, remove the connector and add it again.
* The person is in a Claude Enterprise organization.
* The person is adding the connector for their whole Team organization. Members see the dialog box when they first connect.
* An admin manages how members sign in to your connector.

Some depend on the connector:

* Before it connects, your connector displays a form in Claude, such as a region picker, a field for a server URL, or another required field.
* The person added your server as a custom connector.
* The connector’s button reads **Reconnect** or **Re-authorize**, for example, after a failed connection.

Some depend on where the person connects:

* The person uses Claude for iOS or Claude for Android.
* The person adds a plugin (a bundle of connectors and tools) that includes your connector along with others. The dialog box can still appear later, during the plugin’s setup.

The [test page](https://platform.claude.com/docs/en/manage-claude/oauth-apps/sign-in-from-your-connector-test#test-your-connector) is an exception: it can display the dialog box for Enterprise accounts too.

### Both options in the dialog box work the same way

To find the cause, check these in order:

1. **The browser is logged in to your product:** Your server might skip to your permission screen for both options. Log out and try again.
2. **Your authorization URL has its own `idp_hint` value:** Claude doesn’t add `idp_hint=claude`. Tell Anthropic support that your URL has its own value.
3. **Your server doesn’t read the parameter:** Check the code that handles `idp_hint`.
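
This minimal sketch shows where each cause applies. It assumes that `idp_hint` arrives as a query parameter on the authorization request and that **Use a different login** doesn’t send `idp_hint=claude`. The function names and return values are hypothetical.

```python
from typing import Optional
from urllib.parse import parse_qs, urlsplit


def read_idp_hint(url: str) -> Optional[str]:
    """Return the first idp_hint query value in the URL, or None if it has none."""
    values = parse_qs(urlsplit(url).query, keep_blank_values=True).get("idp_hint")
    return values[0] if values else None


def next_page(request_url: str, logged_in: bool) -> str:
    """Choose the page for an authorization request. Page names are hypothetical."""
    # Cause 1: an existing session skips the branch, so both options look the same.
    if logged_in:
        return "permission_screen"
    # Cause 3: without this check, both options lead to your login page.
    # Assumption: only Continue with Claude sends idp_hint=claude.
    if read_idp_hint(request_url) == "claude":
        return "claude_sign_in"
    return "login_page"
```

To check the second cause, pass your configured authorization URL to `read_idp_hint`. Any result other than `None` means that the URL has its own value.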

### Your connector is missing or has no test button

Check these causes:

* Your Claude account doesn’t have [both roles](https://platform.claude.com/docs/en/manage-claude/oauth-apps/sign-in-from-your-connector-test#before-you-begin): Console Admin and a role that manages the listing.
* The listing isn’t published, isn’t **Verified**, or has more than one server address.
* The listing’s **Authentication requirement** isn’t **Always required**, or the connector displays a form in Claude before it connects.

### Claude’s approval page reads Can’t sign in to Example

People outside your Claude Console organization see this message when **Who can link** is limited to your organization.

<Warning>
  If Anthropic hasn’t approved the app, members who aren’t test users lose sign-in when you open the app to other people. You can keep up to 10 of them as test users by adding them in the same save.
</Warning>

To fix this, [open the app to other people](https://platform.claude.com/docs/en/manage-claude/oauth-apps/sign-in-with-claude-setup#open-an-organization-app). The result depends on the app’s approval:

* **Anthropic has approved the app:** Anyone can sign in after a few minutes.
* **Anthropic hasn’t approved the app:** Only test users can sign in until it does.

### A tester can’t sign in, and Who can link reads Test users only

Add the tester’s email address to the app’s **Test users** list. See [Add test users](https://platform.claude.com/docs/en/manage-claude/oauth-apps/sign-in-with-claude-setup#manage-test-users).

### Claude’s request is gone when the person returns

If your session cookie is `SameSite=Strict`, change it to `SameSite=Lax`, because browsers don’t send a `Strict` cookie when another site sends the person back to yours. If your server resets the session at login, carry the request over to the new session.
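
This minimal sketch applies both fixes. The `sid` cookie name, the `pending_authorization` key, the in-memory store, and the function names are hypothetical, and your web framework might already provide equivalents.

```python
import secrets
from http.cookies import SimpleCookie
from typing import Any, Dict

# Hypothetical in-memory session store and key for Claude's saved request.
sessions: Dict[str, Dict[str, Any]] = {}
PENDING_KEY = "pending_authorization"


def session_cookie(session_id: str) -> str:
    """Build the value of a Set-Cookie header for the session."""
    cookie = SimpleCookie()
    cookie["sid"] = session_id  # Hypothetical cookie name.
    cookie["sid"]["path"] = "/"
    cookie["sid"]["secure"] = True
    cookie["sid"]["httponly"] = True
    # Browsers send Lax cookies on top-level GET navigations from another site.
    cookie["sid"]["samesite"] = "Lax"
    return cookie["sid"].OutputString()


def rotate_session(old_id: str, user_id: str) -> str:
    """Replace the session at login and keep only Claude's pending request."""
    old = sessions.pop(old_id, {})
    new: Dict[str, Any] = {"user_id": user_id}
    if PENDING_KEY in old:
        new[PENDING_KEY] = old[PENDING_KEY]
    new_id = secrets.token_hex(32)
    sessions[new_id] = new
    return new_id
```

Issuing a new session ID at login still protects against session fixation. The sketch copies only the pending request, so other pre-login state is discarded.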

### The browser stays on your page after a form post

If your Content Security Policy has a `form-action` directive, the directive can block the redirect that follows the post. Add `https://auth.claude.com` and the origin of Claude’s `redirect_uri` to the directive.
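
This minimal sketch builds the directive from a list of redirect URIs. It assumes that your forms post to your own origin (`'self'`). The function names are hypothetical, and `https://client.example/callback` is a placeholder for Claude’s actual `redirect_uri`.

```python
from typing import Iterable
from urllib.parse import urlsplit


def origin(url: str) -> str:
    """Return the scheme, host, and port of a URL, without the path or query."""
    parts = urlsplit(url)
    return f"{parts.scheme}://{parts.netloc}"


def form_action_directive(redirect_uris: Iterable[str]) -> str:
    """Build a form-action directive that allows the redirects after a form post."""
    # Assumption: your forms post to your own origin, so 'self' stays in the list.
    sources = ["'self'", "https://auth.claude.com"]
    for uri in redirect_uris:
        source = origin(uri)
        if source not in sources:  # List each origin once.
            sources.append(source)
    return "form-action " + " ".join(sources)


# Placeholder value: use the redirect_uri that Claude sends to your server.
print(form_action_directive(["https://client.example/callback"]))
# form-action 'self' https://auth.claude.com https://client.example
```

Build the list from redirect URIs that your server has already validated, not from an unchecked request parameter.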

## Special cases

### Submit connectors with the app’s review

When you publish the app, the Console’s dialog box might display **Include your connectors**. Anthropic can then turn on the dialog box in Claude as soon as it approves the app. Include connectors only if you can show the sign-in button to everyone at that point. To include them, follow these steps:

<Steps>
  <Step title="Test each connector">
    Follow [Test your connector](https://platform.claude.com/docs/en/manage-claude/oauth-apps/sign-in-from-your-connector-test#test-your-connector) for each one.
  </Step>

  <Step title="Include the connectors when you publish">
    Start to [publish the app for review](https://platform.claude.com/docs/en/manage-claude/oauth-apps/sign-in-with-claude-setup#publish-the-app). Before you submit, under **Include your connectors**, select up to 10 connectors whose servers use this app’s client ID. The Console submits them right after the app.
  </Step>

  <Step title="Show the button to everyone">
    Show the sign-in button to everyone as soon as the app’s status is **Active**.
  </Step>

  <Step title="Check each connector’s status">
    See the [connector statuses](https://platform.claude.com/docs/en/manage-claude/oauth-apps/sign-in-from-your-connector-test#turn-on-the-dialog-box). Anthropic can approve the app without approving a connector.
  </Step>
</Steps>

If the app is already in review, **Submit for review** under **Connectors** on the **Settings** tab might be available. In place of step 2, use it from your default workspace to add connectors to the same review. The other steps stay the same.

### If a review request is blocked or canceled

Two cases block or cancel a connector review request:

* **A change to the app started a review:** This cancels an open request, and its connectors return to **Test link only** or **Not approved**. Request the review again after the app’s review ends.
* **Your Console organization has a data setting such as zero data retention, HIPAA readiness, or a customer-managed encryption key:** You can’t submit connectors in the Console. Contact Anthropic support instead.