---
title: Verify ID token signatures
url: https://platform.claude.com/docs/en/manage-claude/oauth-apps/sign-in-with-claude-id-token-signatures
description: Check that an ID token came from Anthropic, and fix algorithm errors.
---

<Warning>
  Signing in with Claude is a Beta Service: prerelease software provided under your agreement with Anthropic, such as the [Commercial Terms of Service](https://www.anthropic.com/legal/commercial-terms), and the [Service Specific Terms](https://www.anthropic.com/legal/service-specific-terms). Endpoints, parameters, and behavior can change during the beta. It might not be suitable for production use.
</Warning>

Anthropic signs each ID token from a [sign-in with Claude](https://platform.claude.com/docs/en/manage-claude/oauth-apps/sign-in-with-claude) so that your app can confirm that the token came from Anthropic and wasn’t altered. The signature uses one of two algorithms: ES256 or RS256. Anthropic uses ES256 for your app until you switch the app to RS256 in the Claude Console.

If your library or service rejects the ID token, compare the `alg` value in the token’s header with the algorithm that the library or service expects. If the two differ, or if you have no library, use the first approach that fits:

* **[Set your library or service to ES256](https://platform.claude.com/docs/en/manage-claude/oauth-apps/sign-in-with-claude-id-token-signatures#signing-algorithm):** Use this if your library or service expects RS256 but can verify ES256.
* **[Switch your app to RS256](https://platform.claude.com/docs/en/manage-claude/oauth-apps/sign-in-with-claude-id-token-signatures#switch-to-rs256):** Use this if your library or service can’t verify ES256.
* **[Verify the signature yourself](https://platform.claude.com/docs/en/manage-claude/oauth-apps/sign-in-with-claude-id-token-signatures#verify-the-signature):** Use this if no library selects the key for you.
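
To see which algorithm signed a rejected token, you can decode its header. The following is a minimal Node.js sketch, assuming the token is a standard three-part JWT (`header.payload.signature`, each part base64url-encoded). The function names and the sample token are hypothetical.

```javascript
// Hypothetical helper: decodes the header only. It does NOT verify the signature.
function readHeader(idToken) {
  const parts = idToken.split(".");
  if (parts.length !== 3) {
    throw new Error("Expected a three-part JWT");
  }
  return JSON.parse(Buffer.from(parts[0], "base64url").toString("utf8"));
}

// Hypothetical helper: compares the token's alg with the one your library expects.
function algMatches(idToken, expectedAlg) {
  return readHeader(idToken).alg === expectedAlg;
}

// Hypothetical sample token with placeholder payload and signature parts.
const sampleHeader = JSON.stringify({ alg: "ES256", kid: "example-key" });
const sampleToken = `${Buffer.from(sampleHeader).toString("base64url")}.payload.signature`;

console.log(readHeader(sampleToken).alg); // ES256
console.log(algMatches(sampleToken, "RS256")); // false
```

Use the decoded header only to diagnose the mismatch. Anyone can write a header, so it proves nothing until the signature is verified.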

After the signature check passes, [check the ID token’s claims](https://platform.claude.com/docs/en/manage-claude/oauth-apps/sign-in-with-claude-flow#validate-the-id-token).

## Set your library or service to ES256

Find the algorithm setting in this table or in the docs for your library or service:

| Library or service | Setting |
| ----- | ----- |
| `openid-client` v5 | Set `id_token_signed_response_alg` to `ES256` in the client’s metadata. |
| NextAuth.js v4 | Set `id_token_signed_response_alg` to `ES256` in the provider’s `client` option. |
| Spring Security | Configure a resolver that returns ES256 as the expected algorithm. See [Advanced Configuration](https://docs.spring.io/spring-security/reference/servlet/oauth2/login/advanced.html) for OAuth 2.0 login. |
| WorkOS | In the OIDC connection’s **Advanced settings**, set the WorkOS **ID token signing algorithm** to ES256. See [ID token signing algorithm](https://workos.com/docs/integrations/oidc) in the WorkOS docs. |
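
For the two JavaScript libraries, the setting might look like the following sketch. Only `id_token_signed_response_alg` and where it goes come from the table. The function names and the provider `id` and `name` are assumptions, so adjust them to your app. The sketch leaves out client authentication.

```javascript
// Hypothetical helper: client metadata for openid-client v5.
function openidClientMetadata({ clientId, redirectUri }) {
  return {
    client_id: clientId,
    redirect_uris: [redirectUri],
    response_types: ["code"],
    id_token_signed_response_alg: "ES256", // The algorithm the client accepts.
  };
}

// Hypothetical helper: custom OAuth provider for NextAuth.js v4.
function nextAuthProvider({ clientId, discoveryUrl }) {
  return {
    id: "claude", // Assumption: any ID you choose.
    name: "Claude", // Assumption: any display name you choose.
    type: "oauth",
    wellKnown: discoveryUrl,
    clientId,
    idToken: true,
    authorization: { params: { scope: "openid email" } },
    client: { id_token_signed_response_alg: "ES256" },
    // Maps the ID token claims to a user, keyed by the sub claim.
    profile: (claims) => ({ id: claims.sub }),
  };
}
```

With `openid-client` v5, pass the metadata to `new issuer.Client(...)`. With NextAuth.js v4, add the provider object to the `providers` array.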

## Switch your app to RS256

The switch takes effect within 2 minutes. Until then, an ID token might use either algorithm, so accept both if you can. A library that accepts only one algorithm might reject some sign-ins during that window.
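
If you control the list of accepted algorithms, one way to handle the window is sketched here. The 2-minute value comes from this page. The extra margin, the function name, and recording the time you saved the change (`savedAtMs`) are assumptions.

```javascript
const SWITCH_WINDOW_MS = 2 * 60 * 1000; // The switch takes effect within 2 minutes.
const MARGIN_MS = 60 * 1000; // Assumption: slack for in-flight sign-ins and clock skew.

// Hypothetical helper. savedAtMs is null while the switch is planned but not yet saved.
function acceptedAlgorithms({ target, savedAtMs }, nowMs = Date.now()) {
  const switching =
    savedAtMs === null || nowMs < savedAtMs + SWITCH_WINDOW_MS + MARGIN_MS;
  // Accept both algorithms during the switch, then only the new one.
  return switching ? ["ES256", "RS256"] : [target];
}
```

Deploying this before you save the change means that your app already accepts both algorithms when the first token with the new one arrives.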

To switch, you need the Admin role in your Claude Console organization. Open your app from the [OAuth apps](https://platform.claude.com/customers/oauth-apps) page. On the **Settings** tab, set **ID token signing algorithm** to **RS256** and click **Save changes**.

Only this switch changes how Anthropic signs your ID tokens. A setting in your library or service changes only what it accepts.

The switch applies to both sign-ins and token refreshes. It doesn’t change `sub` or revoke refresh tokens. To switch back, set **ID token signing algorithm** to **ES256**.

## Verify the signature yourself

The ID token’s header names the algorithm (`alg`) and the key (`kid`) that signed it. For the key types, see [Signing algorithm and keys](https://platform.claude.com/docs/en/manage-claude/oauth-apps/sign-in-with-claude-scopes-tokens-and-claims#signing-algorithm-and-keys). To verify the signature, follow these steps:

1. Fetch the keys from the `jwks_uri` in the [discovery document](https://platform.claude.com/docs/en/manage-claude/oauth-apps/sign-in-with-claude-scopes-tokens-and-claims#discovery-document-values).
2. Check that `alg` matches the **ID token signing algorithm** on your app’s **Settings** tab in the Claude Console. Reject any other algorithm. During an [algorithm switch](https://platform.claude.com/docs/en/manage-claude/oauth-apps/sign-in-with-claude-id-token-signatures#switch-to-rs256), accept both ES256 and RS256.
3. Select the key whose `kid` and `alg` match the header.
4. If no key matches, fetch the keys again and retry the match, because the keys rotate.
5. If there’s still no match, reject the ID token.
6. Verify the signature with the selected key, using a cryptography library for your language. If verification fails, reject the ID token.
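
These steps can be sketched with the built-in `crypto` module in Node.js 18 or later. This is a minimal example, assuming that `jwks_uri` returns a standard JWK Set (`{ "keys": [...] }`). The names `createVerifier`, `discoveryUrl`, `allowedAlgs`, and `fetchJson` are hypothetical.

```javascript
const crypto = require("node:crypto");

const decodeJson = (part) => JSON.parse(Buffer.from(part, "base64url").toString("utf8"));

async function defaultFetchJson(url) {
  const response = await fetch(url);
  if (!response.ok) throw new Error(`Request to ${url} failed: ${response.status}`);
  return response.json();
}

// Hypothetical factory. allowedAlgs should contain only "ES256" and/or "RS256".
function createVerifier({ discoveryUrl, allowedAlgs, fetchJson = defaultFetchJson }) {
  let keys = null; // Cached between calls.

  // Step 1: read jwks_uri from the discovery document, then fetch the keys.
  async function loadKeys() {
    const { jwks_uri } = await fetchJson(discoveryUrl);
    keys = (await fetchJson(jwks_uri)).keys; // Assumption: standard JWK Set shape.
  }

  return async function verifySignature(idToken) {
    const parts = idToken.split(".");
    if (parts.length !== 3) throw new Error("Malformed ID token");
    const header = decodeJson(parts[0]);
    if (keys === null) await loadKeys();

    // Step 2: reject any algorithm that your app isn't set to use.
    if (!allowedAlgs.includes(header.alg)) throw new Error("Unexpected alg");

    // Steps 3 to 5: match kid and alg, refetch once, then reject.
    const findKey = () => keys.find((k) => k.kid === header.kid && k.alg === header.alg);
    let jwk = findKey();
    if (!jwk) {
      await loadKeys();
      jwk = findKey();
    }
    if (!jwk) throw new Error("No matching key");

    // Step 6: both algorithms hash "header.payload" with SHA-256.
    const key = crypto.createPublicKey({ key: jwk, format: "jwk" });
    // JWTs encode ES256 signatures as raw r || s, not the DER form Node.js expects by default.
    const keyOptions = header.alg === "ES256" ? { key, dsaEncoding: "ieee-p1363" } : key;
    const valid = crypto.verify(
      "sha256",
      Buffer.from(`${parts[0]}.${parts[1]}`),
      keyOptions,
      Buffer.from(parts[2], "base64url"),
    );
    if (!valid) throw new Error("Invalid signature");

    return decodeJson(parts[1]); // The claims still need their own checks.
  };
}
```

The allowed algorithms come from your own configuration, never from the token, so a forged header can’t choose how it’s verified. In production, consider limiting how often an unknown `kid` can trigger a refetch.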
